# Artifacts in Claude Science
Source: https://claude.com/docs/claude-science-in-claude/artifacts

Open, comment on, and share your Claude Science results in Claude, and see how each result was made.

> [!NOTE]
>
> **Claude Science has moved into Claude.** The standalone Claude Science desktop app has closed, and Claude Science is now available to [turn on in Claude](/docs/claude-science-in-claude/overview#turn-on-claude-science). If you used the app before, [add your work to Claude](https://claude.ai/move-claude-science) or see the [migration FAQ](/docs/claude-science/migration-faq).

Artifacts are the figures, tables, and other files that Claude makes from your analysis and sends you in the chat. If you need a file in another format, ask Claude for it.

> [!NOTE]
>
> These cases are covered on other pages:
>
> * **Sharing results or writing them up together**: see [Work with your team](/docs/claude-science-in-claude/work-with-your-team)
> * **Artifacts in Claude in general**: see [What are artifacts and how do I use them?](https://support.claude.com/en/articles/17153992)

On Team and Enterprise plans, interactive viewers, comments, and the LaTeX editor require **Artifacts** to be turned on. If you don't see these features, ask an Owner to check [**Organization settings > Artifacts**](https://claude.ai/admin-settings/artifacts).

## Question or refine a result with Claude

Open a figure, table, or notebook file and click the part you want to ask about or change, or drag across an area of a figure. Then write a comment. Select **Send** to send it to Claude now, or **Queue** to collect several comments and send them together.

## Open a file you attached

To explore a protein structure, molecule, sequence alignment, genome track, or notebook that you attached, open the chat on a computer and select the file. It opens in an interactive viewer. In HIPAA organizations and some Enterprise organizations, including those with the [Compliance API](/docs/claude-science-in-claude/overview#compliance-api-coverage) turned on, the file opens as plain text instead.
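
If a file opens as plain text, you can still inspect it with a short script. This is a minimal sketch, assuming the attachment is a sequence alignment in FASTA format with `-` as the gap character and a name on every header line. The function names and sequences are hypothetical and aren't part of Claude Science.

```python
def parse_fasta(text: str) -> dict[str, str]:
    """Map each record name to its sequence (assumes FASTA input)."""
    records: dict[str, str] = {}
    name = None
    for raw in text.splitlines():
        line = raw.strip()
        if not line:
            continue
        if line.startswith(">"):
            # Use the first word of the header as the record name.
            name = line[1:].split()[0]
            records[name] = ""
        elif name is not None:
            # Sequences can wrap across several lines.
            records[name] += line
    return records


def conserved_columns(records: dict[str, str]) -> list[int]:
    """Return 1-based columns where every sequence has the same non-gap residue."""
    seqs = list(records.values())
    if len({len(s) for s in seqs}) != 1:
        raise ValueError("aligned sequences must all have the same length")
    return [
        i
        for i, column in enumerate(zip(*seqs), start=1)
        if len(set(column)) == 1 and column[0] != "-"
    ]


# Hypothetical alignment, for illustration only.
alignment = ">seq_a\nMKV-LA\n>seq_b\nMKVQLA\n>seq_c\nMRV-LS\n"
print(conserved_columns(parse_fasta(alignment)))  # [1, 3, 5]
```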

## Get a report or export an analysis

Ask Claude for a report of your analysis, with numbers footnoted to their sources. You can ask for the report as a Word file. To hand an analysis to a colleague, ask Claude to export it. The export includes a summary, the notebook, the package list, and the results, but not your input data files.
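
Because the export leaves out input data, a colleague who wants to rerun the analysis needs their own copy of those files. One way to confirm that both copies match is to compare checksums. This is a minimal sketch, assuming each person keeps the inputs in a local folder. The helper functions and file names are hypothetical and aren't part of the export.

```python
import hashlib
import tempfile
from pathlib import Path


def build_manifest(data_dir: Path) -> dict[str, str]:
    """Map each file's relative path to its SHA-256 digest."""
    return {
        path.relative_to(data_dir).as_posix(): hashlib.sha256(path.read_bytes()).hexdigest()
        for path in sorted(data_dir.rglob("*"))
        if path.is_file()
    }


def find_mismatches(manifest: dict[str, str], data_dir: Path) -> list[str]:
    """List files from the manifest that are missing or differ in data_dir."""
    local = build_manifest(data_dir)
    return sorted(name for name, digest in manifest.items() if local.get(name) != digest)


# Hypothetical files: the recipient has counts.csv but not samples.csv.
with tempfile.TemporaryDirectory() as sender, tempfile.TemporaryDirectory() as recipient:
    (Path(sender) / "counts.csv").write_text("gene,count\nA,10\n")
    (Path(sender) / "samples.csv").write_text("sample\ns1\n")
    (Path(recipient) / "counts.csv").write_text("gene,count\nA,10\n")

    manifest = build_manifest(Path(sender))
    problems = find_mismatches(manifest, Path(recipient))

print(problems)  # ['samples.csv']
```

The sketch reads each file into memory, so hash very large files in chunks instead.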

You can also ask for an interactive page with viewers for your results, such as protein structures, molecules, or tables: "Make a page that shows this structure and lets me click each binding site."

## Edit a LaTeX document

On Pro, Max, Ultra, and most Team plans, a `.tex` file that Claude sends in a chat opens directly in an editor. On Enterprise plans, or if your file opens with an **Edit** button, follow these steps:

1. Open a `.tex` file that Claude sent you to see its **Source**, and its **PDF** if Claude compiled one.
2. For a file made in the cloud, select **Make PDF** if there's no PDF, or **Recompile** if the PDF is out of date.
3. To change the document, select **Edit**, make your changes, then select **Done**. Claude saves the file and compiles a new PDF.

If Claude made the file on [your own compute](/docs/claude-science-in-claude/your-own-compute), **Done** saves your changes without compiling them, so ask Claude for a new PDF.
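
Since saving on your own compute doesn't recompile, the PDF can fall behind its source. This minimal sketch flags that case by comparing modification times. It assumes you can reach both files on disk and that the PDF sits next to the `.tex` file with the same base name. The function and `report.tex` are hypothetical.

```python
import os
import tempfile
from pathlib import Path


def pdf_needs_rebuild(tex: Path) -> bool:
    """Return True if the matching PDF is missing or older than the .tex file."""
    # Assumption: report.tex compiles to report.pdf in the same folder.
    pdf = tex.with_suffix(".pdf")
    return not pdf.exists() or pdf.stat().st_mtime < tex.stat().st_mtime


# Hypothetical files with fixed timestamps: the source is newer than the PDF.
with tempfile.TemporaryDirectory() as folder:
    tex = Path(folder) / "report.tex"
    pdf = Path(folder) / "report.pdf"
    tex.write_text("\\documentclass{article}\n")
    pdf.write_bytes(b"placeholder")
    os.utime(pdf, (1_000, 1_000))  # (access time, modification time)
    os.utime(tex, (2_000, 2_000))
    stale = pdf_needs_rebuild(tex)

print(stale)  # True
```

The check looks only at the main file, so edits to included files or figures don't trigger it.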

## See how a result was made

Open a figure, table, or other scientific result and select **Details** to see its version, when it was made, the code behind it, and the packages that code used. Figures, tables, and protein structures made in the cloud also list the data files behind them. Figures and tables made on your own computer or server list the files named in their code.
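
The package list can help when you reproduce a result elsewhere. This is a minimal sketch, assuming the result used Python packages and that you've written them down as `name==version` lines. That format, the helper functions, and the package names are assumptions for illustration, not the layout that **Details** uses.

```python
from importlib import metadata
from typing import Callable, Optional


def installed_version(name: str) -> Optional[str]:
    """Return the locally installed version, or None if it isn't installed."""
    try:
        return metadata.version(name)
    except metadata.PackageNotFoundError:
        return None


def parse_pins(text: str) -> dict[str, str]:
    """Parse name==version lines (assumed format), skipping blanks and comments."""
    pins = {}
    for raw in text.splitlines():
        line = raw.strip()
        if line and not line.startswith("#"):
            name, _, version = line.partition("==")
            pins[name.strip()] = version.strip()
    return pins


def find_differences(
    pins: dict[str, str],
    lookup: Callable[[str], Optional[str]] = installed_version,
) -> dict[str, tuple[str, Optional[str]]]:
    """Map each mismatched package to (recorded version, local version)."""
    differences = {}
    for name, recorded in pins.items():
        local = lookup(name)
        if local != recorded:
            differences[name] = (recorded, local)
    return differences


# Hypothetical packages; a dict stands in for the local environment.
pins = parse_pins("pkg-a==1.2.0\npkg-b==0.9.1\npkg-c==3.0.0\n")
fake_env = {"pkg-a": "1.2.0", "pkg-b": "1.0.0"}
differences = find_differences(pins, fake_env.get)
print(differences)  # {'pkg-b': ('0.9.1', '1.0.0'), 'pkg-c': ('3.0.0', None)}
```

Call `find_differences(pins)` without the second argument to check your real environment.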

After Claude has run code with Claude Science, select **Notebook** (the book icon) at the top of the chat to see that code step by step, with its results and figures. You can't edit or run code there, but you can download it as a Jupyter notebook.
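
A Jupyter notebook is a JSON file, so you can read the downloaded code without launching Jupyter. This is a minimal sketch, assuming the download uses the standard version 4 notebook format. The `code_steps` helper and the sample cells are hypothetical.

```python
import json


def code_steps(notebook_json: str) -> list[str]:
    """Return the source of each code cell, in order (assumes nbformat 4)."""
    notebook = json.loads(notebook_json)
    steps = []
    for cell in notebook["cells"]:
        if cell["cell_type"] != "code":
            continue
        source = cell["source"]
        # The format allows either one string or a list of lines.
        steps.append(source if isinstance(source, str) else "".join(source))
    return steps


# Hypothetical notebook, reduced to the fields this sketch reads.
sample = json.dumps({
    "cells": [
        {"cell_type": "markdown", "source": ["# Load data"]},
        {"cell_type": "code", "source": ["x = [1, 2, 3]\n", "total = sum(x)"]},
        {"cell_type": "code", "source": "print(total)"},
    ]
})

for number, step in enumerate(code_steps(sample), start=1):
    print(f"--- step {number} ---\n{step}")
```

To use it on a real download, pass in the text of the `.ipynb` file.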

To see how a number or figure was made, ask Claude. After Claude has run code with Claude Science, you can have it check its work: run the Reviewer from the chat's activity panel, or turn on [auto-review](/docs/claude-science-in-claude/core-concepts#auto-review). Auto-review draws down your usage faster. Claude can make mistakes, so check any result yourself before you rely on it.
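
One way to check a result is to recompute it from your own data. This minimal sketch assumes the reported number is the mean of a CSV column, written as a plain decimal, and accepts any difference that rounding could explain. The data, the `expression` column, and the reported value are hypothetical.

```python
import csv
import io
from statistics import fmean


def column_mean(csv_text: str, column: str) -> float:
    """Compute the mean of one numeric CSV column."""
    rows = csv.DictReader(io.StringIO(csv_text))
    return fmean(float(row[column]) for row in rows)


def matches_reported(value: float, reported: str) -> bool:
    """Check value against a rounded figure such as "4.2"."""
    decimals = len(reported.partition(".")[2])
    # Rounding moves a number by at most half a unit in its last digit.
    tolerance = 0.5 * 10 ** -decimals
    return abs(value - float(reported)) <= tolerance


# Hypothetical data and reported mean.
data = "sample,expression\ns1,3.9\ns2,4.1\ns3,4.6\n"
mean = column_mean(data, "expression")
print(matches_reported(mean, "4.2"))  # True
```

Passing the reported value as a string keeps its precision, so `"4.20"` gets a tighter tolerance than `"4.2"`.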

> [!NOTE]
>
> In the [new version of projects (beta)](https://support.claude.com/en/articles/9517075-what-are-projects#h_e9fb2a161e), open the thread's menu, select **Claude Science** (or **More**), then select **Notebook** or **Review**.

## Share results with teammates

When you [share a chat](https://support.claude.com/en/articles/16762496), teammates get a view-only copy of the conversation so far. To include newer messages, select **Share** in the chat, then select **Update**.

On Team and Enterprise plans, people in your organization can explore figures, tables, protein structures, and other results in interactive viewers. They don't need to add the **Claude Science** plugin, as long as your organization makes it available to them. If they [continue the chat](/docs/claude-science-in-claude/work-with-your-team#continue-a-shared-analysis), they keep a copy of its messages and files.

You can also [share a single result](/docs/claude-science-in-claude/work-with-your-team#share-a-single-result) without sharing the chat.