# Connectors and skills in Claude Science
Source: https://claude.com/docs/claude-science-in-claude/connectors-and-skills

See what each plugin in Claude Science covers, and how its skills and connectors work in a chat.

> [!NOTE]
>
> **Claude Science has moved into Claude.** The standalone Claude Science desktop app has closed, and Claude Science is now available to [turn on in Claude](/docs/claude-science-in-claude/overview#turn-on-claude-science). If you used the app before, [add your work to Claude](https://claude.ai/move-claude-science) or see the [migration FAQ](/docs/claude-science/migration-faq).

Claude Science is a set of plugins. A plugin can bring [skills](/docs/skills/overview) and [connectors](/docs/connectors/getting-started). A skill is a set of instructions that Claude loads when a task calls for them. A connector lets Claude use an outside service.

## What each plugin covers

The **Claude Science** plugin is in the **Claude Science: Research and analysis** set. All the other plugins are in the **Claude Science: Life sciences** set.

| Plugin | What it covers |
| - | - |
| Claude Science | Runs code on your data. Finds and checks papers, makes figures, reads long PDFs, downloads public datasets from Zenodo, and finds US federal funding opportunities on Grants.gov |
| Biomedical literature | PubMed and bioRxiv |
| Gene and protein lookup | Alliance of Genome Resources, Antibody Registry, Ensembl, Ensembl BioMart, Europe PMC, Human Protein Atlas, InterPro, MyGene.info, Ontology Lookup Service, QuickGO, and UniProt |
| Protein structure | AlphaFold DB, EMDB, and RCSB PDB |
| Protein design | Sequence design with ProteinMPNN, SolubleMPNN, and LigandMPNN |
| Small molecules | BindingDB, ChEBI, ChEMBL, PubChem, Rhea, and ZINC22 |
| Human genetics | BioBank Japan, ClinGen, FinnGen, gnomAD, and GWAS Catalog |
| Cancer genomics | cBioPortal, CIViC, ClinicalTrials.gov, and PubMed |
| Gene regulation | JASPAR, Rfam, UCSC Genome Browser, and UniBind |
| Single cell | Combining and annotating cells with scvi-tools, plus CZ CELLxGENE CellGuide and GTEx Portal |
| Pathways | Complex Portal, IntAct, Reactome, and STRING |
| Omics datasets | ArrayExpress, GEO, MetaboLights, MGnify, and PRIDE |
| Drug research | ChEMBL, ClinicalTrials.gov, Drugs@FDA, Open Targets, openFDA (drug labels, adverse event reports, recalls, shortages, and the National Drug Code Directory), and PubMed. Builds a dossier on a disease or condition |
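
Some sources appear under more than one plugin. This small sketch inverts four rows of the table to show which plugins cover a given source. The plugin and source names come from the table, while `PLUGIN_SOURCES` and `plugins_by_source` are hypothetical names for illustration, not part of Claude Science.

```python
from collections import defaultdict

# Hypothetical structure holding four rows copied from the table.
PLUGIN_SOURCES = {
    "Biomedical literature": ["PubMed", "bioRxiv"],
    "Small molecules": ["BindingDB", "ChEBI", "ChEMBL", "PubChem", "Rhea", "ZINC22"],
    "Cancer genomics": ["cBioPortal", "CIViC", "ClinicalTrials.gov", "PubMed"],
    "Drug research": [
        "ChEMBL", "ClinicalTrials.gov", "Drugs@FDA",
        "Open Targets", "openFDA", "PubMed",
    ],
}


def plugins_by_source(table):
    """Hypothetical helper: map each source to the plugins that cover it."""
    index = defaultdict(list)
    for plugin, sources in table.items():
        for source in sources:
            index[source].append(plugin)
    return dict(index)


index = plugins_by_source(PLUGIN_SOURCES)
print(index["PubMed"])
# ['Biomedical literature', 'Cancer genomics', 'Drug research']
```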

When you [connect your own compute](/docs/claude-science-in-claude/your-own-compute) with an NVIDIA GPU, Claude can run AlphaFold2, Boltz-2, DiffDock-L, ESM-2, Borzoi, scGPT, and other models. Claude can also run the six named models through a cloud GPU service's connector, and that service bills you for the use.

Some plugins look things up on public websites. To reach those sites on a Pro, Max, or Ultra plan, Claude usually needs two settings turned on in **Settings > Capabilities**: **Allow plugin-listed web requests** and **Use the internet while making files** (called **Allow network egress** in some accounts). On Team and Enterprise plans, an Owner controls these settings.
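
As a rough checklist, the usual two-setting requirement can be sketched in code. The setting labels and plan names come from this page. The functions `missing_settings` and `who_changes_settings` are hypothetical and don't read your real account.

```python
# Both settings usually need to be on for plugins to reach public websites.
REQUIRED = (
    "Allow plugin-listed web requests",
    "Use the internet while making files",
)

# Some accounts show a different label for the second setting.
ALIASES = {"Allow network egress": "Use the internet while making files"}


def missing_settings(enabled):
    """Hypothetical helper: list the required settings that are still off."""
    normalized = {ALIASES.get(name, name) for name in enabled}
    return [name for name in REQUIRED if name not in normalized]


def who_changes_settings(plan):
    """Hypothetical helper: an Owner controls the settings on Team and Enterprise."""
    return "an Owner" if plan in {"Team", "Enterprise"} else "you"


print(missing_settings({"Allow network egress"}))
# ['Allow plugin-listed web requests']
print(who_changes_settings("Team"))
# an Owner
```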

To see the websites a plugin uses and the terms for its databases and software, open the plugin in **Plugins** or **Customize**, whichever your sidebar shows.

### Use plugins with a domain allowlist

On Team and Enterprise plans, an Owner sets **Domain allowlist** in [**Organization settings > Capabilities**](https://claude.ai/admin-settings/capabilities). When the **Allow network egress** and **Allow plugin-listed web requests** toggles on that page are both on, code in the cloud can make the requests that a member's plugins list, even if **Domain allowlist** is **None**.

* **To use R or install packages in the cloud**: turn on **Allow network egress**. If **Domain allowlist** is **None**, change it to **Package managers only**.
* **To block package installs in the cloud**: set **Domain allowlist** to **None**, and leave package sites out of **Additional allowed domains**.

**Domain allowlist** and **Additional allowed domains** also apply to Cowork tasks and to the virtual machine on members' computers. If members use a package mirror there, keep its host in **Additional allowed domains**.
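
The way these settings combine for code in the cloud can be pictured with a minimal sketch. It covers only the case where **Allow network egress** is on, and it models only the two **Domain allowlist** values named on this page. `OrgSettings`, `cloud_can_reach`, and all the hostnames are hypothetical, so treat this as a mental model rather than the actual enforcement logic.

```python
from dataclasses import dataclass, field

# Stand-in hosts for whatever "Package managers only" covers.
PACKAGE_HOSTS = {"packages.example"}


@dataclass
class OrgSettings:
    """Hypothetical model of Organization settings > Capabilities, with Allow network egress on."""
    allow_plugin_listed_requests: bool
    domain_allowlist: str  # "None" or "Package managers only"
    additional_allowed_domains: set = field(default_factory=set)


def cloud_can_reach(host, plugin_hosts, settings):
    """Hypothetical check: can code in the cloud reach this host?"""
    # Plugin-listed requests work even when the allowlist is "None".
    if settings.allow_plugin_listed_requests and host in plugin_hosts:
        return True
    # Hosts that an Owner added by name, such as a package mirror.
    if host in settings.additional_allowed_domains:
        return True
    # Package sites open up under "Package managers only".
    return settings.domain_allowlist == "Package managers only" and host in PACKAGE_HOSTS


locked = OrgSettings(True, "None")
plugin_hosts = {"plugin-site.example"}
print(cloud_can_reach("plugin-site.example", plugin_hosts, locked))  # True
print(cloud_can_reach("packages.example", plugin_hosts, locked))  # False
```

In this model, **None** blocks package installs only while package sites also stay out of **Additional allowed domains**.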

### Allow a new site from a plugin update

When a plugin update adds a site, the update installs, but the new site waits until you or an Owner allows it. Until then, anything that uses that site may not work.

* **Pro, Max, and Ultra plans**: on claude.ai or in the Claude desktop app, go to [claude.ai/science](https://claude.ai/science) or [**Settings > Capabilities**](https://claude.ai/settings/capabilities). Select **Review** on the notice about new resources, then select **Allow sites** (or **Allow site**) to allow all the new sites listed.
* **Team and Enterprise plans**: an Owner goes to [**Organization settings > Claude Science**](https://claude.ai/admin-settings/claude-science) or [**Organization settings > Capabilities**](https://claude.ai/admin-settings/capabilities). They select **Review** on the notice about new resources, then select **Allow sites** (or **Allow site**) to allow all the new sites listed.

When Claude can't reach a new site, a card may appear under its reply, and you can select **Review** there too. On Team and Enterprise plans, this requires Owner access. After you allow the sites, wait a minute, then select **Try again**.

This wait applies to code that runs in the cloud. Code on [a server, lab machine, or cluster that you connect](/docs/claude-science-in-claude/your-own-compute#on-a-server-lab-machine-or-cluster) may reach a new site before it's allowed, for example [over SSH](/docs/claude-science-in-claude/your-own-compute#connect-over-ssh) or with [the sandbox off](/docs/claude-science-in-claude/your-own-compute#turn-off-the-sandbox). Code in the cloud may also reach the site early if your network settings already name it.
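
One way to picture the review flow is as two sets: the sites a plugin lists and the sites that are allowed. This sketch is a simplification under that assumption. `PluginSites`, its methods, and the hostnames are hypothetical, and the short delay before **Try again** isn't modeled.

```python
class PluginSites:
    """Hypothetical model of listed sites versus allowed sites."""

    def __init__(self, sites):
        self.listed = set(sites)
        self.allowed = set(sites)

    def update(self, new_sites):
        # The update lists new sites but doesn't allow them.
        self.listed |= set(new_sites)

    def waiting(self):
        # Sites that are listed but not yet allowed.
        return self.listed - self.allowed

    def allow_sites(self):
        # Like selecting Allow sites: every new site listed is allowed.
        self.allowed |= self.listed

    def is_held(self, site, runs_in_cloud, named_in_network_settings=()):
        # True when the wait applies. False means the code may reach the site,
        # not that it's guaranteed to.
        return (
            runs_in_cloud
            and site in self.waiting()
            and site not in named_in_network_settings
        )


sites = PluginSites({"old-site.example"})
sites.update({"new-site.example"})
print(sites.is_held("new-site.example", runs_in_cloud=True))  # True
print(sites.is_held("new-site.example", runs_in_cloud=False))  # False
sites.allow_sites()
print(sites.is_held("new-site.example", runs_in_cloud=True))  # False
```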

## Use a skill

Claude can load a skill when your task calls for it. To choose a skill yourself, type `/` in the message box and select it. To use one of the **Claude Science** plugin's skills, ask for what you want: "Use Claude Science to review the literature on this topic."

## Save an API key for a site

You can save your own API key for a site that a plugin uses. On Team and Enterprise plans, an Owner first turns on the **API keys for plugins** toggle in [**Organization settings > Capabilities**](https://claude.ai/admin-settings/capabilities) and, if the site is still waiting for review, [allows the site](#allow-a-new-site-from-a-plugin-update) there.

When Claude needs a key that you haven't saved, a card under its reply lets you add one. To add a key ahead of time:

1. Go to [**Settings > Capabilities**](https://claude.ai/settings/capabilities), and select **Manage** next to **Credentials**.
2. Select **Add key** next to the site, paste your key, and select **Save key**. If the site isn't listed, see [When a service needs an API key](/docs/claude-science-in-claude/troubleshooting#when-a-service-needs-an-api-key).

Anthropic stores the key securely and adds it only to the requests your plugins are allowed to make to that site.

Claude uses a saved key for code that runs in the cloud, in your own chats that aren't shared. Code on [your own compute](/docs/claude-science-in-claude/your-own-compute) or in the new version of projects (beta) doesn't get the key. If the site is in your allowed websites in **Settings > Capabilities**, remove it from that list so that Claude can use the key. On Team and Enterprise plans, ask an Owner to remove it. After the site is removed, code outside your plugins may lose access to it.
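
The conditions for using a saved key can be collected into one check. This is a minimal sketch that assumes a key is already saved and that every condition must hold at once. `RequestContext`, its fields, and `gets_saved_key` are hypothetical names, not a Claude API.

```python
from dataclasses import dataclass, replace


@dataclass(frozen=True)
class RequestContext:
    """Hypothetical description of one request to a site with a saved key."""
    plugin_allowed: bool  # your plugins are allowed to make this request
    runs_in_cloud: bool  # False for code on your own compute
    own_unshared_chat: bool  # your own chat, and it isn't shared
    in_beta_project: bool  # the new version of projects (beta)
    site_in_allowed_websites: bool  # listed in Settings > Capabilities


def gets_saved_key(ctx):
    """Hypothetical check, assuming all of the conditions are required."""
    return (
        ctx.plugin_allowed
        and ctx.runs_in_cloud
        and ctx.own_unshared_chat
        and not ctx.in_beta_project
        and not ctx.site_in_allowed_websites
    )


ok = RequestContext(True, True, True, False, False)
print(gets_saved_key(ok))  # True
# The same request fails the check if the site is in your allowed websites.
print(gets_saved_key(replace(ok, site_in_allowed_websites=True)))  # False
```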

To replace or remove a key, go to **Settings > Capabilities > Credentials**. A removed key stays valid at the site until you revoke it there.

## Connectors that come with plugins

Some Claude Science plugins list connectors: PubMed, bioRxiv, Clinical Trials (for ClinicalTrials.gov), and ChEMBL. On a Pro, Max, or Ultra plan, if **Create and edit files** and **Use the internet while making files** are both on, Claude connects them when you add **Claude Science: Life sciences**. On Team and Enterprise plans, Claude can connect them for members when an Owner turns on **Claude Science: Life sciences**.

When you look for papers, Claude may offer you connectors that search papers in your field.

When you remove a plugin, choose which of its connectors to remove too. Claude can still use the ones you keep.

> [!NOTE]
>
> On Team and Enterprise plans, connectors added with **Claude Science: Life sciences** stay available to members after an Owner turns off **Life sciences** or all of Claude Science. An Owner can remove them in [**Organization settings > Connectors**](https://claude.ai/admin-settings/connectors).
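
The main point is that connectors outlive the plugins that brought them until someone removes them. This sketch assumes the connected services can be treated as a simple set. The connector and setting names come from this page, and the three functions are hypothetical.

```python
LIFE_SCIENCES_CONNECTORS = {"PubMed", "bioRxiv", "Clinical Trials", "ChEMBL"}
REQUIRED_SETTINGS = {"Create and edit files", "Use the internet while making files"}


def add_life_sciences(connected, enabled_settings):
    """Hypothetical: Pro, Max, or Ultra connects only if both settings are on."""
    if REQUIRED_SETTINGS <= set(enabled_settings):
        return connected | LIFE_SCIENCES_CONNECTORS
    return set(connected)


def remove_plugin(connected, connectors_to_remove):
    """Hypothetical: only the connectors you choose are removed with the plugin."""
    return connected - set(connectors_to_remove)


def owner_turns_off_life_sciences(connected):
    """Hypothetical: on Team and Enterprise, the connectors stay available."""
    return set(connected)


connected = add_life_sciences(set(), REQUIRED_SETTINGS)
connected = remove_plugin(connected, {"ChEMBL"})
print(sorted(connected))
# ['Clinical Trials', 'PubMed', 'bioRxiv']
```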

[Connectors](/docs/connectors/getting-started) explains how connectors work in Claude.