# Core concepts in Claude Science
Source: https://claude.com/docs/claude-science-in-claude/core-concepts

Understand how plugins, files, code, and permissions work together in Claude Science.

> [!NOTE]
>
> **Claude Science has moved into Claude.** The standalone Claude Science desktop app has closed, and Claude Science is now available to [turn on in Claude](/docs/claude-science-in-claude/overview#turn-on-claude-science). If you used the app before, [add your work to Claude](https://claude.ai/move-claude-science) or see the [migration FAQ](/docs/claude-science/migration-faq).

Claude Science adds plugins and [interactive viewers](/docs/claude-science-in-claude/interactive-viewers) to Claude. In a chat, Claude writes and runs code to analyze your data, and you explore the results in the viewers.

## How plugins work

A [plugin](/docs/plugins/overview) packages skills, connectors, and commands so that you add them to Claude as one unit. On a Pro, Max, or Ultra plan, you choose which sets of Claude Science plugins to add. On Team and Enterprise plans, an Owner turns on Claude Science.

[Connectors and skills](/docs/claude-science-in-claude/connectors-and-skills) lists each Claude Science plugin and what it covers, and [Get started](/docs/claude-science-in-claude/get-started) shows how to add them.

## How your files are stored

Attach the files you want Claude to use, and Claude sends you the figures, tables, and other files it makes. Anthropic stores these files on its servers with your chat.

* **Encryption**: Anthropic [encrypts your files in transit and at rest](https://trust.anthropic.com/faq).
* **Who can see them**: your files aren't shared with other members unless you [share them](https://support.claude.com/en/articles/10593882-share-and-unshare-chats).
* **Team and Enterprise plans**: your files are stored in your organization's account and kept under its [retention policy](https://privacy.claude.com/en/articles/7996866-how-long-do-you-store-my-organization-s-data). Your organization may be able to access them through [data exports](https://support.claude.com/en/articles/13346720-export-your-organization-s-data).
* **Your own compute**: if you [connect a server, lab machine, or cluster](/docs/claude-science-in-claude/your-own-compute#on-a-server-lab-machine-or-cluster), code can use files where they are. Your chat saves what Claude reads or copies from that machine, what the code prints, and figures and previews of new files.
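
Because your chat saves what the code prints, the way an analysis reports its results affects what leaves your own machine. This minimal sketch reads a file where it is and prints only a summary. The file name, column names, values, and `summarize_column` helper are made up for illustration.

```python
import csv
import statistics
import tempfile
from pathlib import Path


def summarize_column(path, column):
    """Hypothetical helper: read a CSV in place and return only aggregates."""
    with open(path, newline="") as f:
        values = [float(row[column]) for row in csv.DictReader(f)]
    return {"n": len(values), "mean": statistics.mean(values)}


# Made-up stand-in for a file that lives on the connected machine.
with tempfile.TemporaryDirectory() as tmp:
    data = Path(tmp) / "measurements.csv"
    data.write_text("sample,value\na,1.0\nb,2.0\nc,6.0\n")
    summary = summarize_column(data, "value")

# Printed output is saved with the chat, so print the summary, not the rows.
print(summary)  # {'n': 3, 'mean': 3.0}
```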

## How Claude runs code

Claude runs code in the cloud by default, or on [your own compute](/docs/claude-science-in-claude/your-own-compute): your computer, or a server, lab machine, or cluster that you connect.

To see how a number or figure was made, ask Claude. After code runs, use the Reviewer in the chat's activity panel to check Claude's claims and figures against the code and its output. Claude can make mistakes. Check any result yourself before you rely on it.
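
One way to check a result yourself is to recompute it from your data and compare it with the number in Claude's answer. This is a minimal sketch of such a check, not a description of how the Reviewer works. The values, the `matches_reported` helper, and the 1% tolerance are assumptions for illustration.

```python
import math
import statistics


def matches_reported(values, reported_mean, rel_tol=0.01):
    """Hypothetical helper: recompute a mean and compare it with a reported one."""
    recomputed = statistics.mean(values)
    # Assumption: a 1% relative tolerance is enough to allow for rounding.
    return math.isclose(recomputed, reported_mean, rel_tol=rel_tol)


values = [4.8, 5.1, 5.0, 5.3]  # Made-up measurements with a mean of 5.05.

print(matches_reported(values, 5.05))  # True
print(matches_reported(values, 5.5))   # False
```

A relative tolerance keeps a rounded figure from counting as a mismatch. Pick one that fits the precision your work needs.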

For the languages and packages Claude can use, and how long your data stays loaded between steps, see [Tools and environments](/docs/claude-science-in-claude/tools-and-environments).

## Auto-review

Auto-review has Claude check its work when it finishes an analysis in which it ran code. It's off by default. To use it, go to [claude.ai/science](https://claude.ai/science) and turn on **Auto-review**. You can also turn it on or off from **Reviewer settings**, the icon beside **Review** in the chat's activity panel. On Team and Enterprise plans, an Owner needs to allow it first. If auto-review is off, you can still [run the Reviewer on demand](/docs/claude-science-in-claude/overview#check-claude%E2%80%99s-work).

> [!WARNING]
>
> Auto-review draws down your usage faster, including usage credits. Each review, and any fix that follows, counts toward your usage.

* **What it does**: the review checks Claude's answer, figures, and files against the code and output behind them. Claude then tries to fix serious mistakes, which can mean running code again.
* **Results**: a line under Claude's answer shows the review's progress and how it ended. If you send a message while a review is running, Claude doesn't fix what that review finds. To have Claude fix what the latest review found, select **Fix all** on that review's line.
* **Limits**: the review can miss things, doesn't check outside sources, can't always open files on your own compute, and may cover only part of a very long analysis. It runs at most once per message you send, and up to 20 times per chat in 24 hours.
* **Usage credits**: auto-review keeps running when your chat uses usage credits instead of your plan's included usage. You then see a notice above the message box, where you can select **Turn off auto-review** to turn it off for all your chats. That also stops an automatic review that's running in the chat you have open.
* **Where it works**: on a computer, at claude.ai or in the Claude desktop app. It doesn't run in Cowork or scheduled tasks, and some chats don't support it. If a review doesn't start, select **Review** in the chat's activity panel, or ask Claude to check its work.

### Auto-review on Team and Enterprise plans

Auto-review is off by default for your organization. If you're an Owner, go to [**Organization settings > Claude Science**](https://claude.ai/admin-settings/claude-science) and turn on **Auto-review for Claude Science sessions**. Each member can then turn on auto-review for themselves. Members without access can still [run the Reviewer on demand](/docs/claude-science-in-claude/overview#check-claude%E2%80%99s-work).

> [!WARNING]
>
> Auto-review draws down usage faster for members who turn it on, and can increase your organization's spend.

If your Enterprise organization uses [custom roles](https://claude.ai/admin-settings/roles), also turn on **Auto-review** under **Claude Science in Claude** for the roles that need it. Auto-review isn't available to every Enterprise organization yet.
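
Several settings have to line up before auto-review is on for a given person. This minimal sketch restates those conditions as a checklist. The `auto_review_enabled` function and its parameters are hypothetical names, not a Claude API. It covers settings only, and assumes the chat itself supports auto-review.

```python
def auto_review_enabled(plan, member_on, org_on=False,
                        uses_custom_roles=False, role_on=False,
                        available_to_org=True):
    """Hypothetical checklist. Assumes the chat itself supports auto-review."""
    if not member_on:
        return False  # Off by default until the person turns it on.
    if plan in {"Pro", "Max", "Ultra"}:
        return True  # No Owner setting applies on these plans.
    if plan == "Team":
        return org_on  # An Owner has to allow it first.
    if plan == "Enterprise":
        # With custom roles, the member's role also needs Auto-review turned on.
        role_ok = role_on or not uses_custom_roles
        return available_to_org and org_on and role_ok
    raise ValueError(f"unknown plan: {plan}")


print(auto_review_enabled("Pro", member_on=True))   # True
print(auto_review_enabled("Team", member_on=True))  # False
print(auto_review_enabled("Enterprise", member_on=True, org_on=True,
                          uses_custom_roles=True))  # False
```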

## When Claude shows a plan

Before long work, or when a choice is yours to make, Claude may show you a plan. You can ask Claude to show a plan first, or to skip it. When a plan appears, approve it to let Claude start, tell Claude what to change, or edit the plan yourself.

## Permission settings

A permission setting in the message box controls how independently Claude works:

* **Auto**: Claude keeps working without stopping to ask about each step, and [automated safety checks](https://support.claude.com/en/articles/13345190-get-started-with-claude-cowork#h_c274f6c9b5) run before it takes most actions.
* **Manual**: Claude asks before using new tools or opening new sites.

The setting applies to the whole conversation, and you can change it at any time. For more, see [Claude Cowork and chat are one Claude](https://support.claude.com/en/articles/16761823).
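
This simplified sketch contrasts when each setting pauses for your approval before opening a site. The `asks_first` function and the site names are hypothetical. In **Manual**, Claude asks before acting on a site for the first time, unless you've already allowed it. In **Auto**, Claude keeps working without stopping to ask about each step. The sketch leaves out the automated safety checks.

```python
def asks_first(setting, site, approved):
    """Hypothetical model: does Claude ask before opening this site?"""
    if setting == "Auto":
        # Doesn't stop to ask about each step. Safety checks aren't modeled here.
        return False
    if setting == "Manual":
        # Asks the first time, unless you've already allowed the site.
        return site not in approved
    raise ValueError(f"unknown setting: {setting}")


approved = {"example.com"}  # Made-up name for a site you already allowed.

print(asks_first("Manual", "example.com", approved))  # False
print(asks_first("Manual", "example.org", approved))  # True
print(asks_first("Auto", "example.org", approved))    # False
```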