# Find which Claude Science you have
Source: https://claude.com/docs/claude-science-in-claude/find-your-claude-science

Tell whether you have the old Claude Science desktop app or the current Claude Science in Claude by checking how you got it and where you open it.

> [!NOTE]
>
> **Claude Science has moved into Claude.** The standalone Claude Science desktop app has closed, and Claude Science is now available to [turn on in Claude](/docs/claude-science-in-claude/overview#turn-on-claude-science). If you used the app before, [add your work to Claude](https://claude.ai/move-claude-science) or see the [migration FAQ](/docs/claude-science/migration-faq).

The Claude Science desktop app is a separate app that runs on your computer or on a Linux server. The current Claude Science is part of Claude, where it adds tools for scientific research to your chats on web, desktop, and mobile. Each has its own documentation. Access to the Claude Science desktop app ended on December 16, 2026 (January 8, 2027, for Enterprise).

On screen, both are called **Claude Science**, so the name alone won't tell them apart. Check how you got yours and where you open it.

This table compares the two and links to each one's docs.

| What to check | Claude Science desktop app (closed) | Claude Science (current) |
| - | - | - |
| How you got it | You downloaded a separate app called Claude Science, or ran its install command on Linux | You or your organization added it to Claude, which you use on claude.ai or in the Claude desktop app |
| Where you open it | The separate Claude Science app, or the `claude-science` command | A chat in Claude on web, desktop, or mobile |
| The address, if it opens in a browser | An address on your own computer that starts with `http://localhost` | claude.ai |
| Docs to read | [Claude Science desktop app overview](/docs/claude-science/overview) | [Claude Science overview](/docs/claude-science-in-claude/overview), or [Get started](/docs/claude-science-in-claude/get-started) if you haven't added it |

The version you run on a Linux server with the `claude-science` command also counts as the Claude Science desktop app.
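
If you'd rather script these checks, here is a minimal sketch of two of them: the browser address and the `claude-science` command. The names `identify_from_address` and `has_desktop_command` are hypothetical helpers, not part of either product. The sketch assumes that the address you pass in is the one where Claude Science is open.

```python
import shutil
from typing import Optional
from urllib.parse import urlparse

# Labels copied from the column headers of the comparison table.
DESKTOP_APP = "Claude Science desktop app (closed)"
CURRENT = "Claude Science (current)"


def identify_from_address(address: str) -> Optional[str]:
    """Hypothetical helper: map a browser address to a version, or None."""
    # Browsers often hide the scheme, so add "//" to let urlparse find the host.
    if "://" not in address:
        address = "//" + address
    host = urlparse(address).hostname
    # Assumption: this is the address where Claude Science is open.
    if host == "localhost":
        return DESKTOP_APP
    if host == "claude.ai":
        return CURRENT
    return None  # The table doesn't cover any other host.


def has_desktop_command(search_path: Optional[str] = None) -> bool:
    """Hypothetical helper: report whether `claude-science` can be found."""
    # shutil.which searches PATH when search_path is None.
    return shutil.which("claude-science", path=search_path) is not None


if __name__ == "__main__":
    print(identify_from_address("http://localhost"))
    print(identify_from_address("https://claude.ai/science"))
    print("claude-science found:", has_desktop_command())
```

Finding the command only suggests that the desktop app is installed on that machine. It doesn't tell you whether the current Claude Science is also on in Claude.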

## Check whether Claude Science is on

Go to [claude.ai/science](https://claude.ai/science) to see whether Claude Science is turned on for you. If you're on a Team or Enterprise plan and can't add it, ask an Owner.

## Claude Science desktop app versus Claude desktop app

The Claude Science desktop app is separate from the Claude desktop app, which is the app for using Claude on your computer. If you opened Claude Science in a chat inside the Claude desktop app, you're using the current Claude Science.

## Move from the Claude Science desktop app to Claude

If you used the Claude Science desktop app, go to [claude.ai/move-claude-science](https://claude.ai/move-claude-science) to add a copy of your work from the app to Claude or to get answers about moving. On Team and Enterprise plans, an admin may need to allow this first.

To see what changes when you work in Claude, read [how Claude Science compares with the old desktop app](/docs/claude-science-in-claude/whats-different-in-claude).