# Get started with Claude Science
Source: https://claude.com/docs/claude-science-in-claude/get-started

Add Claude Science to your account, attach a file, and run your first analysis in a chat.

> [!NOTE]
>
> **Claude Science has moved into Claude.** The standalone Claude Science desktop app has closed, and Claude Science is now available to [turn on in Claude](/docs/claude-science-in-claude/overview#turn-on-claude-science). If you used the app before, [add your work to Claude](https://claude.ai/move-claude-science) or see the [migration FAQ](/docs/claude-science/migration-faq).

Claude Science is a set of plugins and interactive viewers for analyzing data, searching the literature, and exploring your results in a chat. To find out who can use it, see [the overview](/docs/claude-science-in-claude/overview#who-can-use-claude-science-in-claude).

## Add Claude Science

On a Pro, Max, or Ultra plan, add the plugins at [claude.ai/science](https://claude.ai/science) on a computer. After you add them, you can use them on your phone or tablet, too.

On Team and Enterprise plans, an Owner turns on Claude Science first, in [**Organization settings > Claude Science**](https://claude.ai/admin-settings/claude-science). If an Owner hasn't already installed the plugins for you, add them at [claude.ai/science](https://claude.ai/science).

If your organization hasn't set up Claude Science and allows requests for it, select **Request access** at [claude.ai/science](https://claude.ai/science) to ask an Owner. On a Team plan, Claude may also offer **Request access** in a chat on your computer. Owners find your request on the [**Requests** tab](https://claude.ai/admin-settings/notifications?tab=requests) in **Organization settings**, under **Notifications** or **Home**.

**1. Open setup**

* **From claude.ai/science**: go to [claude.ai/science](https://claude.ai/science) and turn on Claude Science.
* **From a chat**: Claude may offer to set it up when your question suits it, or when you ask for it. If you selected **Not now** earlier, go to [claude.ai/science](https://claude.ai/science).

**2. Choose what to add**

Add Research and analysis on its own, or add both sets of plugins:

* **Claude Science: Research and analysis**: the **Claude Science** plugin, for any field of research. With its skills, you can analyze data, check papers, and make figures with Claude.
* **Claude Science: Life sciences**: plugins for genetics, proteins, drug research, and other life sciences fields. This set also connects Claude to PubMed, bioRxiv, ChEMBL, Clinical Trials, and other research databases. To use it, you also need the Research and analysis set.

To see what each plugin covers, go to [Connectors and skills](/docs/claude-science-in-claude/connectors-and-skills).

**3. Check the settings**

Review these settings, which control what Claude Science can do:

* **Create and edit files** (in some accounts, **Code execution and file creation**): lets Claude run code. Without it, Claude Science can't run analyses or skills in chats.
* **Allow plugin-listed web requests**: lets Claude look things up on the websites that the plugins list. Without it, the plugins are limited.
* **Use the internet while making files**: lets Claude install packages. Claude also needs it to reach the websites that the plugins list.
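
Reaching a plugin's websites takes two of these settings. The following minimal sketch models that dependency. The class, field, and capability names are hypothetical and aren't part of any Claude API.

```python
from dataclasses import dataclass


@dataclass(frozen=True)
class Settings:
    """Hypothetical model of the three settings; not a Claude API."""

    create_and_edit_files: bool
    allow_plugin_web_requests: bool
    internet_while_making_files: bool


def capabilities(s: Settings) -> dict:
    """Map each capability to whether these settings allow it."""
    return {
        # Analyses and skills need code execution.
        "run_analyses": s.create_and_edit_files,
        # Installing packages needs internet access.
        "install_packages": s.internet_while_making_files,
        # Plugin-listed websites need both web-related settings.
        "reach_plugin_websites": (
            s.allow_plugin_web_requests and s.internet_while_making_files
        ),
    }


# Web requests are allowed, but internet access is off.
print(capabilities(Settings(True, True, False)))
```

In this model, turning on **Allow plugin-listed web requests** isn't enough by itself: Claude still can't reach those websites until **Use the internet while making files** is on.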

**4. Start using the plugins**

Bring Claude a question from your research, or [run your first analysis](#run-your-first-analysis). If Claude can't reach a website or database yet, wait a few minutes and start a new chat. If it still can't, see [Troubleshooting](/docs/claude-science-in-claude/troubleshooting#when-claude-can%E2%80%99t-reach-a-website-or-database).

Claude Science works in chats on your phone, but to explore results in interactive viewers, you need to open the chat on a computer. To add or manage plugins later, go to [claude.ai/science](https://claude.ai/science) on a computer.

## Run your first analysis

To run an analysis, you need the **Claude Science: Research and analysis** set. To start without your own data, open an example session at [claude.ai/science](https://claude.ai/science) and send a message at the end to continue it in your own chat.

**1. Attach a file**

Start a new chat and [attach your data](https://support.claude.com/en/articles/8241126). To use a whole folder, open the Claude desktop app, select **+** in the message box, and then select **Add folder**.
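
If you want a small file to practice with, you can generate one. This is a minimal sketch that prints synthetic data for a treated group and a control group as CSV. The column names, group sizes, means, and spread are made up for illustration, and Claude Science doesn't require this layout.

```python
import csv
import random
import sys


def make_rows(n_per_group=30, seed=0):
    """Return synthetic rows; every value here is made up for practice."""
    rng = random.Random(seed)  # A fixed seed makes the file reproducible.
    rows = []
    # Hypothetical group means; both groups share a standard deviation of 2.
    for group, center in (("control", 10.0), ("treated", 11.5)):
        for i in range(1, n_per_group + 1):
            rows.append(
                {
                    "sample_id": f"{group}_{i}",
                    "group": group,
                    "value": round(rng.gauss(center, 2.0), 2),
                }
            )
    return rows


if __name__ == "__main__":
    # Hypothetical column names: one row per sample.
    writer = csv.DictWriter(
        sys.stdout, fieldnames=["sample_id", "group", "value"], lineterminator="\n"
    )
    writer.writeheader()
    writer.writerows(make_rows())
```

For example, save the script as `make_practice_data.py`, run `python make_practice_data.py > practice.csv`, and attach `practice.csv`. Both file names are placeholders.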

**2. Ask your question**

Select **Science** in the message box's **+** menu or name Claude Science in your message, then ask about your file. This example asks Claude to compare two groups:

```text
Use Claude Science to test whether the treated and control groups in this
file differ. Tell me which test you'd use and why before you run it, then
make a figure.
```
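
The test that Claude proposes depends on your data, so its code may look different from this. To show what a two-group comparison can involve, here is a minimal sketch of one option, a two-sided permutation test on the difference in means. The `group` and `value` columns, the function names, and the sample values are hypothetical.

```python
import csv
import io
import random
from statistics import fmean


def load_groups(lines):
    """Split CSV rows by group; assumes hypothetical `group` and `value` columns."""
    groups = {"treated": [], "control": []}
    for row in csv.DictReader(lines):
        groups[row["group"]].append(float(row["value"]))
    return groups["treated"], groups["control"]


def permutation_test(a, b, n_shuffles=10_000, seed=0):
    """Return the difference in means and an estimated two-sided p-value."""
    rng = random.Random(seed)
    observed = fmean(a) - fmean(b)
    pooled = list(a) + list(b)
    extreme = 0
    for _ in range(n_shuffles):
        # Shuffling the pooled values reassigns group labels at random.
        rng.shuffle(pooled)
        diff = fmean(pooled[: len(a)]) - fmean(pooled[len(a) :])
        # The small tolerance keeps floating-point ties counted as extreme.
        if abs(diff) >= abs(observed) - 1e-12:
            extreme += 1
    # Adding 1 counts the observed labeling, so the estimate is never 0.
    return observed, (extreme + 1) / (n_shuffles + 1)


# Made-up values that stand in for an attached file.
sample = io.StringIO(
    "group,value\n"
    "treated,12.1\ntreated,11.4\ntreated,13.0\ntreated,12.5\n"
    "control,10.2\ncontrol,9.8\ncontrol,11.0\ncontrol,10.5\n"
)
treated, control = load_groups(sample)
print(permutation_test(treated, control))
```

This test assumes that samples are interchangeable between groups when the treatment has no effect. Paired or repeated measurements break that assumption, which is one reason to ask Claude to explain its choice before it runs anything.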

**3. Approve the code, if asked**

If Claude asks before it runs code, check the code and approve it. To have Claude ask less often, change the [permission setting](/docs/claude-science-in-claude/core-concepts#permission-settings) in the message box from **Manual** to **Auto**.

**4. Review your results**

Claude runs the analysis and returns figures, tables, and other files in the chat. Open a figure or table, select the part you want to question or change, and [write a comment](/docs/claude-science-in-claude/artifacts#question-or-refine-a-result-with-claude) for Claude.

When a chat is idle, data loaded in memory may be cleared. Claude can load it again when you continue.

## Next steps

* [Core concepts in Claude Science](/docs/claude-science-in-claude/core-concepts)
* [Connectors and skills](/docs/claude-science-in-claude/connectors-and-skills), which lists what each plugin covers
* [What's different in Claude](/docs/claude-science-in-claude/whats-different-in-claude), if you used the Claude Science desktop app