# Interactive viewers in Claude Science
Source: https://claude.com/docs/claude-science-in-claude/interactive-viewers

Explore single-cell maps, gene expression, proteins, molecules, genome tracks, and animations in Claude, and ask about what you see.

> [!NOTE]
>
> **Claude Science has moved into Claude.** The standalone Claude Science desktop app has closed, and Claude Science is now available to [turn on in Claude](/docs/claude-science-in-claude/overview#turn-on-claude-science). If you used the app before, [add your work to Claude](https://claude.ai/move-claude-science) or see the [migration FAQ](/docs/claude-science/migration-faq).

Interactive viewers let you explore scientific results beside your chat. After you [add Claude Science](/docs/claude-science-in-claude/get-started), open a chat on a computer and select a result in Claude's answer.

> [!NOTE]
>
> To comment on figures, tables, and notebooks, or to edit a LaTeX document, see [Artifacts](/docs/claude-science-in-claude/artifacts).

## Explore cell types in single-cell data

Attach your data, such as an `.h5ad` file, and ask Claude which cell types it contains. Claude sends a map of your cells with its answer.

![Single-cell map in which each dot is a cell, colored and labeled by cell type. Tabs above the map change the coloring to response, gene, or sample.](https://mintcdn.com/claude-ai/XBkNKFMlzTI2U3jx/images/claude-science-in-claude/cell-map.png?fit=max\&auto=format\&n=XBkNKFMlzTI2U3jx\&q=85\&s=12b8af76bb5f3be1e1aaec14f8331220)

* **Learn about a cell type**: select its name to see how many cells it has and which genes mark it.
* **See where a gene is active**: select **Gene** and search for it. If the gene isn't in the map, ask Claude to add it.
* **Ask about a group of cells**: click **Select**, draw around the cells, then click **Ask Claude**.
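Drawing around cells amounts to finding the dots that fall inside a shape. The following is a minimal sketch of that idea using a ray-casting point-in-polygon test, not how the viewer is built. The cell records, coordinates, and the `inside` helper are hypothetical.

```python
from collections import Counter


def inside(point, polygon):
    """Hypothetical helper: True if point is inside polygon (even-odd rule)."""
    x, y = point
    result = False
    # Walk each edge, including the one that closes the shape.
    for (x1, y1), (x2, y2) in zip(polygon, polygon[1:] + polygon[:1]):
        if (y1 > y) != (y2 > y):  # the edge spans the point's height
            x_cross = x1 + (y - y1) * (x2 - x1) / (y2 - y1)
            if x < x_cross:  # a ray cast to the right crosses this edge
                result = not result
    return result


# Made-up cells: each has a type and a position on the 2D map.
cells = [
    {"type": "T cell", "xy": (1.0, 1.0)},
    {"type": "T cell", "xy": (1.5, 2.0)},
    {"type": "B cell", "xy": (2.5, 1.5)},
    {"type": "B cell", "xy": (6.0, 5.0)},
]
drawn_shape = [(0, 0), (3, 0), (3, 3), (0, 3)]

selected = [cell for cell in cells if inside(cell["xy"], drawn_shape)]
type_counts = Counter(cell["type"] for cell in selected)
print(dict(type_counts))  # {'T cell': 2, 'B cell': 1}
```

A drawn group can mix cell types, as it does here.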

## Compare gene expression between groups

Attach your counts or statistical test results, and ask Claude which genes or pathways differ between your groups. You can compare proteins the same way.

![Volcano plot of genes that differ between untreated and dexamethasone-treated samples, with the genes that pass both cutoffs in color and the top ones named.](https://mintcdn.com/claude-ai/XBkNKFMlzTI2U3jx/images/claude-science-in-claude/gene-expression.png?fit=max\&auto=format\&n=XBkNKFMlzTI2U3jx\&q=85\&s=b9551eba23f85bd4b8b5e7fd41bea917)

Switch between these views of the same results:

* **Heatmap**: see the top genes' levels in each sample. This view needs your counts, so test results alone aren't enough.
* **Volcano**: see how much each gene changes and how strong the evidence is. Drag the cutoffs to change which genes pass.
* **Genes**: look up a gene's fold change and adjusted p-value.
* **Pathways**: see which sets of related genes change together.

To follow one gene from view to view, search for it.
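In the **Volcano** view, a gene passes when it clears both cutoffs: size of change and strength of evidence. This sketch shows the idea, assuming log2 fold changes and Benjamini-Hochberg adjusted p-values. Your analysis may use a different adjustment. The gene names, values, default cutoffs, and function names are hypothetical.

```python
def benjamini_hochberg(p_values):
    """Return Benjamini-Hochberg adjusted p-values in the input order."""
    n = len(p_values)
    order = sorted(range(n), key=lambda i: p_values[i])
    adjusted = [0.0] * n
    running_min = 1.0
    # Go from the largest p-value to the smallest so the results stay monotonic.
    for rank in range(n, 0, -1):
        i = order[rank - 1]
        running_min = min(running_min, p_values[i] * n / rank)
        adjusted[i] = running_min
    return adjusted


def passing_genes(results, min_log2fc=1.0, max_padj=0.05):
    """Keep genes that pass both cutoffs (the defaults are assumptions)."""
    padj = benjamini_hochberg([p for _, _, p in results])
    return [
        gene
        for (gene, log2fc, _), q in zip(results, padj)
        if abs(log2fc) >= min_log2fc and q < max_padj
    ]


# Made-up results: (gene, log2 fold change, raw p-value).
results = [
    ("GENE_A", 2.1, 0.001),
    ("GENE_B", 0.3, 0.002),
    ("GENE_C", -1.5, 0.03),
    ("GENE_D", 1.2, 0.4),
]

print(passing_genes(results))                  # ['GENE_A', 'GENE_C']
print(passing_genes(results, min_log2fc=2.0))  # ['GENE_A']
```

`GENE_B` has strong evidence but a small change, and `GENE_D` has a large change but weak evidence, so neither passes. Raising `min_log2fc` is like dragging the fold-change cutoff outward.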

## Explore proteins, molecules, and sequences

Ask Claude for a structure, molecule, alignment, or genome file. For example: "Get the structure of human hemoglobin as a PDB file."

To convert a protein's `.cif` file that Claude sent in your chat to PDB format, open it, select **Download**, then select **PDB**. Conversion works for structures of up to 35,000 atoms.
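To estimate whether a structure fits the 35,000-atom limit, you can count its atom rows. This sketch assumes each atom row starts with `ATOM` or `HETATM`, as in typical Protein Data Bank mmCIF files. The `count_atoms` helper and the sample text are hypothetical.

```python
MAX_ATOMS = 35_000  # conversion limit stated on this page


def count_atoms(lines):
    """Hypothetical helper: count rows whose first field is ATOM or HETATM."""
    return sum(1 for line in lines if line.split()[:1] in (["ATOM"], ["HETATM"]))


# Made-up, shortened mmCIF text. Real files have many more columns.
sample_cif = """\
loop_
_atom_site.group_PDB
_atom_site.id
_atom_site.type_symbol
ATOM   1 N
ATOM   2 C
HETATM 3 FE
"""

n_atoms = count_atoms(sample_cif.splitlines())
print(n_atoms, n_atoms <= MAX_ATOMS)  # 3 True
```

For a file on disk, pass the open file object to `count_atoms`. A file with several models lists atoms once per model, so the count covers all models together.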

> [!NOTE]
>
> You can view a protein's `.pdb` or `.cif` file in 3D without adding Claude Science, including on the Free plan. On a computer, select the file in your chat. To comment on the structure or convert it, [add Claude Science](/docs/claude-science-in-claude/get-started) on a paid plan. Team and Enterprise plans need **Artifacts** turned on, and in some organizations, [attached files open as text](/docs/claude-science-in-claude/artifacts#open-a-file-you-attached).

![Four viewers: a protein structure with its sequence below, a grid of molecule drawings, a colored sequence alignment, and variants along a chromosome.](https://mintcdn.com/claude-ai/XBkNKFMlzTI2U3jx/images/claude-science-in-claude/proteins-molecules-sequences.png?fit=max\&auto=format\&n=XBkNKFMlzTI2U3jx\&q=85\&s=b0a8ff4da2e0fcd89678b9be5eed8d6e)

| Result | What you can do | Files |
| - | - | - |
| Proteins and other 3D structures | Turn the structure, change its style, and find residues in its sequence | `.pdb`, `.cif`, `.mol2`, `.xyz` |
| Small molecules | Compare drawings, formulas, and molecular weights | `.mol`, `.sdf` |
| Sequence alignments | Search the sequences and change how they're colored | `.aln`, `.sto`, `.afa` |
| Genome tracks | Jump to a position and zoom in on variants, genes, or regions | `.vcf`, `.bed`, `.gff3`, `.gtf` |
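If you have many files, you can check them against this table by extension. The sketch below assumes the extension alone decides the result type and ignores letter case. The `result_type` helper and the file names are hypothetical.

```python
from pathlib import Path

# Extensions copied from the table on this page.
RESULT_TYPES = {
    "3D structure": {".pdb", ".cif", ".mol2", ".xyz"},
    "small molecule": {".mol", ".sdf"},
    "sequence alignment": {".aln", ".sto", ".afa"},
    "genome track": {".vcf", ".bed", ".gff3", ".gtf"},
}


def result_type(filename):
    """Hypothetical helper: return the matching result type, or None."""
    suffix = Path(filename).suffix.lower()
    for name, extensions in RESULT_TYPES.items():
        if suffix in extensions:
            return name
    return None


print(result_type("hemoglobin.pdb"))   # 3D structure
print(result_type("variants.vcf.gz"))  # None
```

The compressed file returns `None` because its last extension, `.gz`, isn't in the table.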

To change the style or color of a protein's chains, open the protein in your chat and select **Properties**. To come back to a view while you explore, select **Scenes**, then **Save scene**. Scenes are temporary, and you lose them when you reload the page.

## Edit a molecule

On a computer, ask Claude for a molecule file, open it, and select **Edit** to draw your changes. Select **Done**, then select **Save** to have Claude save your edit.

In a shared chat, select **Done** to add your drawing to your message, then ask Claude to save it.

## Save or share a cell map or gene expression view

To save the view as a PNG, select the download icon inside the viewer. To save the data file instead, select the download icon at the top of the panel.

Cell map and gene expression files include your sample names and gene levels. Check them before you [share the chat](/docs/claude-science-in-claude/work-with-your-team#share-an-analysis) or [share a single result](/docs/claude-science-in-claude/work-with-your-team#share-a-single-result).
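One way to keep sample names out of shared results is to replace them before you attach your data. This sketch assumes a counts CSV with gene names in the first column and one uniquely named column per sample. The `mask_samples` helper and the data are hypothetical.

```python
import csv
import io


def mask_samples(csv_text):
    """Hypothetical helper: swap sample names in the header for neutral labels."""
    rows = list(csv.reader(io.StringIO(csv_text)))
    header = rows[0]
    # Map each original sample name to sample_1, sample_2, and so on.
    key = {name: f"sample_{i}" for i, name in enumerate(header[1:], start=1)}
    rows[0] = [header[0]] + [key[name] for name in header[1:]]
    out = io.StringIO()
    csv.writer(out, lineterminator="\n").writerows(rows)
    return out.getvalue(), key


# Made-up counts table.
counts = "gene,patient_smith,patient_jones\nGENE_A,10,25\nGENE_B,7,3\n"

masked, key = mask_samples(counts)
print(masked.splitlines()[0])  # gene,sample_1,sample_2
```

Keep `key` private so you can map labels back later. The gene levels are unchanged, so they still need a check before you share.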

## Animate your data

Attach data that changes over time, or ask Claude to run a simulation, then ask for an animation. For example: "Animate how these cells close the wound." You can also ask for an interactive chart, network, 3D view, or map.

* **Watch it change**: play or pause the animation, or drag the slider to a point in time.
* **Look closer**: zoom in, or point to the data to read its values.
* **Focus on one part**: select a name in the legend to hide or show it.
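As a sketch of data that changes over time, the code below builds a CSV with one row per time point and group. It assumes a toy model in which both wound edges advance at a constant speed. The layout, column names, and numbers are illustrative assumptions, not a format Claude requires.

```python
import csv
import io

START_WIDTH_UM = 600  # made-up starting wound width, in micrometers
EDGE_SPEED_UM_PER_H = {"control": 10, "treated": 20}  # made-up speeds


def wound_width(hour, speed):
    """Toy model: two edges move inward, and the width can't go below zero."""
    return max(0, START_WIDTH_UM - 2 * speed * hour)


rows = [
    {"hour": hour, "group": group, "width_um": wound_width(hour, speed)}
    for hour in range(0, 25, 6)
    for group, speed in EDGE_SPEED_UM_PER_H.items()
]

# Write the rows as CSV text that could be saved and attached.
buffer = io.StringIO()
writer = csv.DictWriter(buffer, ["hour", "group", "width_um"], lineterminator="\n")
writer.writeheader()
writer.writerows(rows)
print(buffer.getvalue())
```

With this layout, `hour` is a natural fit for the time slider and `group` for the names in the legend.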

Animations and other interactive results include the data they show, so check them before you [share the chat](/docs/claude-science-in-claude/work-with-your-team#share-an-analysis) or [share a single result](/docs/claude-science-in-claude/work-with-your-team#share-a-single-result).

Animations aren't available in the [new version of projects (beta)](https://support.claude.com/en/articles/9517075-what-are-projects#h_e9fb2a161e). To get one, start a chat outside the project.

## When a result opens as text

* **On a phone or tablet**: you see a picture of the result or its text. To explore it, open the chat on a computer.
* **If it's an animation in your own chat**: reload the page.
* **If the file is over 10 MB**: ask Claude for a smaller one, such as one region of the genome.
* **On a Team or Enterprise plan**: ask an Owner to check that **Artifacts** is on in [**Organization settings > Artifacts**](https://claude.ai/admin-settings/artifacts).
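Cutting a genome file down to one region is one way to get under 10 MB. This sketch does it for an uncompressed `.vcf` file, matching on each variant's start position only. It assumes 10 MB means 10,000,000 bytes. The `vcf_region` helper, the region, and the variants are hypothetical.

```python
MAX_BYTES = 10_000_000  # assumption: 10 MB counted in decimal units


def vcf_region(lines, chrom, start, end):
    """Hypothetical helper: yield header lines and variants with start <= POS <= end."""
    for line in lines:
        if line.startswith("#"):
            yield line  # keep the header so the file stays valid
            continue
        fields = line.split("\t", 2)  # CHROM and POS are the first two columns
        if fields[0] == chrom and start <= int(fields[1]) <= end:
            yield line


# Made-up VCF lines.
vcf_lines = [
    "##fileformat=VCFv4.2\n",
    "#CHROM\tPOS\tID\tREF\tALT\tQUAL\tFILTER\tINFO\n",
    "chr1\t1500\t.\tA\tG\t50\tPASS\t.\n",
    "chr1\t9000\t.\tC\tT\t50\tPASS\t.\n",
    "chr2\t1500\t.\tG\tA\t50\tPASS\t.\n",
]

subset = list(vcf_region(vcf_lines, "chr1", 1000, 2000))
size = len("".join(subset).encode("utf-8"))
print(len(subset), size <= MAX_BYTES)  # 3 True
```

Because `vcf_region` yields one line at a time, you can pass it an open file and write the output to a new file without loading the whole input into memory.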