# Claude Science
Source: https://claude.com/docs/claude-science-in-claude/overview

Claude Science adds tools for scientific research to Claude. Learn what it does, who can use it, and where to start.

> [!NOTE]
>
> **Claude Science has moved into Claude.** The standalone Claude Science desktop app has closed, and Claude Science is now available to [turn on in Claude](/docs/claude-science-in-claude/overview#turn-on-claude-science). If you used the app before, [add your work to Claude](https://claude.ai/move-claude-science) or see the [migration FAQ](/docs/claude-science/migration-faq).

[Claude Science](https://claude.ai/science) adds tools for scientific research to Claude. Once it's turned on, you can use it in chat on the web, desktop, and mobile.

## Turn on Claude Science

* **Pro, Max, and Ultra:** Go to [claude.ai/science](https://claude.ai/science), select **Turn on Claude Science**, and follow the steps to set it up.
* **Team and Enterprise:** If you're an Owner, go to [**Organization settings > Claude Science**](https://claude.ai/admin-settings/claude-science), select **Set up**, and follow the steps. If setup asks you to turn on **Chat and Cowork unified**, first [check who gets it](/docs/claude-science/migration-faq#admin-faqs), because turning it on can give it to your whole organization. After setup, members go to [claude.ai/science](https://claude.ai/science) and select **Turn on Claude Science**, unless an Owner installed it for them.
* **HIPAA compliance enabled:** See [HIPAA organizations](#hipaa-organizations).
* **Zero data retention for Claude Code:** See [Organizations with zero data retention](#organizations-with-zero-data-retention).
* **Keeping Chat and Cowork unified off:** See [Organizations without Chat and Cowork unified](#organizations-without-chat-and-cowork-unified).
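
An organization can match more than one item in this list. The following minimal sketch picks a starting point. `Account` and `where_to_start` are hypothetical names, not a Claude API. The order of the checks is also an assumption: it puts HIPAA first because the Cowork paths aren't available when HIPAA compliance is enabled.

```python
from dataclasses import dataclass

INDIVIDUAL_PLANS = {"Pro", "Max", "Ultra"}
ORGANIZATION_PLANS = {"Team", "Enterprise"}


@dataclass(frozen=True)
class Account:
    """Hypothetical summary of a plan and its organization settings."""

    plan: str
    hipaa: bool = False
    zdr: bool = False  # zero data retention for Claude Code
    unified: bool = True  # False if Chat and Cowork unified stays off


def where_to_start(account: Account) -> str:
    if account.plan in INDIVIDUAL_PLANS:
        return "claude.ai/science"
    if account.plan not in ORGANIZATION_PLANS:
        raise ValueError(f"Plan not listed for Claude Science: {account.plan}")
    # Assumed precedence: HIPAA, then ZDR, then unified turned off.
    if account.hipaa:
        return "HIPAA organizations"
    if account.zdr:
        return "Organizations with zero data retention"
    if not account.unified:
        return "Organizations without Chat and Cowork unified"
    return "Organization settings > Claude Science"


print(where_to_start(Account("Enterprise", hipaa=True, zdr=True)))
# HIPAA organizations
```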

## What you can do with Claude Science

Point Claude at your raw data and work through your question together. You guide the analysis while Claude cleans the data, writes and runs the code, and makes the figures for your paper. Together, you can:

* **Decide what to test next:** Talk through your results with Claude. It checks papers and scientific databases, proposes hypotheses for you to refine, and designs the experiments with you.
* **Get figures ready to publish:** Click part of a figure and tell Claude what to change. Explore cell types, gene expression, and proteins in [interactive viewers](/docs/claude-science-in-claude/interactive-viewers).
* **Run large jobs where your data is:** Claude can work [on your lab machine or cluster](/docs/claude-science-in-claude/your-own-compute), and run AlphaFold2, Boltz-2, and other models on your GPUs.
* **Check how a result was made:** See [the code that produced it](/docs/claude-science-in-claude/artifacts), or download the analysis as a Jupyter notebook to explore in your own tools.

Claude can review the literature and draft your manuscript, too. To [work with your team](/docs/claude-science-in-claude/work-with-your-team), share an analysis or write up results together.

You can use the **Claude Science** plugin in any field of research. The [**Claude Science: Life sciences**](/docs/claude-science-in-claude/connectors-and-skills#what-each-plugin-covers) plugins cover multidisciplinary work across biology, chemistry, and clinical research.

In the [new version of projects (beta)](https://support.claude.com/en/articles/9517075-what-are-projects#h_e9fb2a161e), Claude Science works in projects that are private to you, but not yet in shared ones.

## Who can use Claude Science

You need a Pro, Max, Ultra, Team, or Enterprise plan. On Team and Enterprise plans, an Owner turns it on once it's available for your organization.

Claude Science is in beta. It isn't yet available to some Enterprise organizations, or to organizations whose data and compliance configuration it doesn't support.

## HIPAA organizations

Claude Science is not HIPAA eligible, and your Business Associate Agreement (BAA) doesn't cover it. That exclusion includes the files you add and the code Claude runs on Anthropic's servers. You must keep protected health information (PHI) out of Claude Science. Give access only to members who don't use PHI in Claude.

You don't need to turn on Claude Science to [let members add their work](/docs/claude-science/migration-faq#admin-faqs) from the standalone app, which they can do until March 31, 2027.

### Set up Claude Science in a HIPAA organization

Where it's available, an Owner can still choose to turn on Claude Science, at your organization's own risk:

1. If you don't have the [unified HIPAA configuration](https://support.claude.com/en/articles/17318731) yet, members [back up their Cowork and Claude Code work](https://support.claude.com/en/articles/17318731#h_b88fe29411), then the Primary Owner applies the configuration. If you have zero data retention, first contact your Anthropic account team to request the configuration. Applying it can't be undone, and your organization loses Claude Tag, Claude Code Review, Claude Security, and [some other features](https://support.claude.com/en/articles/17318731#h_a469256e6b). It also [ends zero data retention for Claude Code](https://support.claude.com/en/articles/17318731#h_4ba8fc7e17), if you have it.
2. Decide who should get **Chat and Cowork unified**. Turning it on gives it to everyone with a User, Admin, or Owner role.
   * To leave members out, first give them a [custom role](https://support.claude.com/en/articles/13930452-manage-custom-roles-on-enterprise-plans) with the features they need, set their role to **Custom**, and check that none of their custom roles includes **Chat and Cowork unified**.
   * At least an hour after the configuration is applied, an Owner goes to [**Organization settings > Capabilities**](https://claude.ai/admin-settings/capabilities) and turns on **Cloud code execution and file creation**, then **Chat and Cowork unified**.
   * If you use custom roles, uncheck any that shouldn't get it, and make sure the rest include **Chat** and **Code execution and file creation**. Editing a role changes it for everyone who has it.
3. An Owner checks that [**Skills**](https://claude.ai/admin-settings/skills?tab=policy) is on in **Organization settings**. For [interactive viewers](/docs/claude-science-in-claude/interactive-viewers), comments, and the LaTeX editor, also check that [**Artifacts**](https://claude.ai/admin-settings/artifacts) is on. Applying the configuration can turn both off. Before turning them on, review [what your BAA covers](https://support.claude.com/en/articles/17318731#h_4ac1002022).
4. An Owner selects **Set up** in [**Organization settings > Claude Science**](https://claude.ai/admin-settings/claude-science), accepts the notice, and chooses who gets access.
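
The role rules in step 2 are easy to get wrong, so it can help to list who would get access before you turn anything on. This is a minimal sketch over data you enter by hand. The role names and both functions are hypothetical. It assumes that a member with the **Custom** role gets **Chat and Cowork unified** if any one of their custom roles includes it.

```python
UNIFIED = "Chat and Cowork unified"
ALSO_NEEDED = {"Chat", "Code execution and file creation"}
STANDARD_ROLES = {"User", "Admin", "Owner"}

# Hypothetical custom roles, mapped to the features each one includes.
role_features = {
    "Clinical staff": {"Chat"},
    "Bench research": {UNIFIED, "Chat"},
}


def gets_unified(role: str, custom_roles: list[str]) -> bool:
    if role in STANDARD_ROLES:
        return True
    if role == "Custom":
        # Assumption: one custom role with the feature is enough to grant it.
        return any(UNIFIED in role_features[name] for name in custom_roles)
    raise ValueError(f"Role not covered by this sketch: {role}")


def incomplete_roles() -> dict[str, list[str]]:
    """Return roles that include unified but lack a feature it needs."""
    return {
        name: sorted(ALSO_NEEDED - features)
        for name, features in role_features.items()
        if UNIFIED in features and not ALSO_NEEDED <= features
    }


print(gets_unified("Custom", ["Clinical staff"]))  # False
print(gets_unified("Custom", ["Clinical staff", "Bench research"]))  # True
print(incomplete_roles())
# {'Bench research': ['Code execution and file creation']}
```

The second call shows why you check all of a member's custom roles, not only the one you created to leave them out.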

To let plugins look things up on research sites such as UniProt, an Owner turns on the **Allow network egress** and **Allow plugin-listed web requests** toggles in [**Organization settings > Capabilities**](https://claude.ai/admin-settings/capabilities) and accepts the notices. Claude can then send data to those sites. These two settings also apply outside Claude Science.

An Owner can also [let members run code on their own computers and over SSH](/docs/claude-science-in-claude/your-own-compute#hipaa-organizations).

## Organizations with zero data retention

If your organization has zero data retention (ZDR) for Claude Code, you can't use Claude Science in chat. You can use it in Cowork on your own computer, unless your organization also has HIPAA compliance enabled or uses a customer-managed encryption key for only some workspaces. Cowork sessions are [not covered by ZDR](https://code.claude.com/docs/en/zero-data-retention#what-zdr-does-not-cover). If a customer-managed key covers your whole organization, also see [these steps and limits](/docs/claude-science-in-claude/your-own-compute#organizations-with-customer-managed-encryption-keys).

To set up Claude Science in Cowork:

1. An Owner checks that [Cowork is on](/docs/cowork/team-enterprise-legacy#turn-cowork-on-or-off), selects **Set up** in [**Organization settings > Claude Science**](https://claude.ai/admin-settings/claude-science), and turns on [**Members' computers**](/docs/claude-science-in-claude/your-own-compute#team-and-enterprise-plans).
2. Members add **Claude Science** from **Plugins** or **Customize** in the sidebar, unless an Owner installed it for them.
3. Members start a Cowork task in the Claude desktop app, version 19.28495.1 or later.

To use PubMed, UniProt, and other research sites in Cowork, an Owner turns on **Allow network egress** in **Organization settings > Capabilities**, then adds the sites from **Science sites** in **Organization settings > Claude Science**. This puts them in your organization's allowed domains. Claude can then send data to those sites, and some sites can pass that data on.

You can also use a server or cluster from Cowork. In the desktop app, go to [**Science**](https://claude.ai/desktop/science) in the sidebar and select **Add compute** under **Remote compute**. Pick or add a machine to [connect over SSH](/docs/claude-science-in-claude/your-own-compute#connect-over-ssh), select **Start new task**, then send your message.

To use the Reviewer, start a new Cowork task in the Claude desktop app, version 19.56994.0 or later. After Claude has used Claude Science in the task, select **Review** in the task's side panel. Auto-review doesn't run in Cowork, but [interactive viewers](/docs/claude-science-in-claude/interactive-viewers) work there.
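
Cowork tasks and the Reviewer have different minimum app versions. If you check versions across many computers, a minimal sketch like this one can help. It assumes that versions are dot-separated integers ordered from left to right, and that you collect each installed version yourself. The function names are hypothetical.

```python
# Minimum desktop app versions stated on this page.
MINIMUM_VERSIONS = {
    "Cowork task": "19.28495.1",
    "Reviewer": "19.56994.0",
}


def parse_version(version: str) -> tuple[int, ...]:
    # Assumption: every part is an integer, with no suffix such as "-beta".
    return tuple(int(part) for part in version.split("."))


def supported_features(installed: str) -> list[str]:
    current = parse_version(installed)
    return [
        feature
        for feature, minimum in MINIMUM_VERSIONS.items()
        if current >= parse_version(minimum)
    ]


# The installed versions below are made up for illustration.
print(supported_features("19.30000.0"))  # ['Cowork task']
print(supported_features("19.100000.0"))  # ['Cowork task', 'Reviewer']
```

Compare the parts as integers. As plain text, `19.100000.0` sorts before `19.56994.0`, so a string comparison would wrongly reject it.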

## Organizations without Chat and Cowork unified

Claude Science works best with **Chat and Cowork unified** [turned on](/docs/claude-science/migration-faq#admin-faqs). If your Team or Enterprise organization keeps it off, you can still use Claude Science in Cowork tasks on your own computer, with fewer features. It doesn't run in Cowork tasks in the cloud. This option isn't available if your organization has HIPAA compliance enabled or uses a customer-managed encryption key for only some workspaces. If a customer-managed key covers your whole organization, also see [these steps and limits](/docs/claude-science-in-claude/your-own-compute#organizations-with-customer-managed-encryption-keys).
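
The availability rule depends on two settings: HIPAA compliance and how much of the organization a customer-managed key covers. The same exclusions apply to organizations with zero data retention. This minimal sketch restates the rule. `KeyScope` and `local_cowork_status` are hypothetical names, and the sketch assumes that Claude Science is otherwise available to the organization.

```python
from enum import Enum


class KeyScope(Enum):
    """Hypothetical labels for customer-managed encryption key coverage."""

    NONE = "no customer-managed key"
    SOME_WORKSPACES = "some workspaces"
    WHOLE_ORGANIZATION = "whole organization"


def local_cowork_status(hipaa: bool, key_scope: KeyScope) -> str:
    # Either condition alone rules out Claude Science in Cowork tasks on members' computers.
    if hipaa or key_scope is KeyScope.SOME_WORKSPACES:
        return "unavailable"
    if key_scope is KeyScope.WHOLE_ORGANIZATION:
        return "available, with extra steps and limits"
    return "available"


for scope in KeyScope:
    print(f"{scope.value}: {local_cowork_status(False, scope)}")
# no customer-managed key: available
# some workspaces: unavailable
# whole organization: available, with extra steps and limits
```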

### How Claude Science differs in Cowork

Compare the main differences before you choose.

| Difference | Chat and Cowork unified (recommended) | Cowork only |
| - | - | - |
| **Where you use it** | Web, desktop, and mobile | Desktop app on Mac or Windows |
| **Where code runs** | In the cloud, on your computer, or on a server or cluster | On your computer (without its GPU), or on a server or cluster over SSH |
| **Work from the standalone app** | Pick up where you left off | Download your files and start a new task |
| **Sharing with teammates** | Share a link to your analysis | Send them the files |
| **Saved API keys and editable plans** | Included | Not included |

When your organization moves to **Chat and Cowork unified**, Claude Science moves from Cowork tasks to chats. You can still open your earlier tasks. To continue one, add its files to a new chat.
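
One way to choose is to list what your team needs and see which needs the **Cowork only** column limits. This minimal sketch restates that column as a lookup. The labels for each need and the `cowork_only_limits` function are hypothetical, and the lookup covers only the differences in the table.

```python
# Hypothetical labels, each mapped to what the Cowork only column offers.
COWORK_ONLY_LIMITS = {
    "web or mobile access": "Desktop app on Mac or Windows only",
    "cloud execution": "Your computer, or a server or cluster over SSH",
    "your computer's GPU": "Not used when code runs on your computer",
    "resume standalone work": "Download your files and start a new task",
    "share by link": "Send teammates the files",
    "saved API keys": "Not included",
    "editable plans": "Not included",
}


def cowork_only_limits(needs: list[str]) -> dict[str, str]:
    # Needs that are not in the lookup are skipped, not confirmed as supported.
    return {need: COWORK_ONLY_LIMITS[need] for need in needs if need in COWORK_ONLY_LIMITS}


print(cowork_only_limits(["cluster over SSH", "share by link"]))
# {'share by link': 'Send teammates the files'}
```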

### Set up Claude Science in Cowork

1. An Owner checks that [Cowork is on](/docs/cowork/team-enterprise-legacy#turn-cowork-on-or-off). If these settings appear, they also need to be on: **Local tasks** in [**Organization settings > Capabilities**](https://claude.ai/admin-settings/capabilities), and **Allow local MCP servers** in [**Organization settings > Connectors**](https://claude.ai/admin-settings/connectors). **Allow local MCP servers** also lets members run local servers they add themselves, and a [device policy](/docs/desktop/enterprise-configuration) can override it.
2. An Owner selects **Set up** in [**Organization settings > Claude Science**](https://claude.ai/admin-settings/claude-science). If it asks where members will use Claude Science, they select **In Cowork only**, then **Continue**.
3. After setup, an Owner checks that [**Members' computers**](/docs/claude-science-in-claude/your-own-compute#team-and-enterprise-plans) is on. If you use custom roles, they also need **Local code execution**.
4. Members add **Claude Science** from **Plugins** or **Customize** in the sidebar, unless an Owner installed it for them.
5. Members start a Cowork task on their computer in the Claude desktop app, version 19.28495.1 or later.
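
The settings in these steps fall into three groups: always required, required only if they appear, and required only for custom roles. This minimal sketch turns them into a checklist. It assumes that you record each setting by hand and leave out any setting your organization doesn't show. `missing_settings` is a hypothetical name, and the sketch doesn't account for device policies.

```python
ALWAYS_REQUIRED = ["Cowork", "Members' computers"]
REQUIRED_IF_SHOWN = ["Local tasks", "Allow local MCP servers"]
REQUIRED_FOR_CUSTOM_ROLES = "Local code execution"


def missing_settings(settings: dict[str, bool], custom_role: bool = False) -> list[str]:
    """Return the settings that still need to be turned on."""
    required = list(ALWAYS_REQUIRED)
    # Assumption: a setting absent from the dict isn't shown to this organization.
    required += [name for name in REQUIRED_IF_SHOWN if name in settings]
    if custom_role:
        required.append(REQUIRED_FOR_CUSTOM_ROLES)
    return [name for name in required if not settings.get(name, False)]


# Made-up values: "Allow local MCP servers" isn't shown in this example.
observed = {"Cowork": True, "Members' computers": True, "Local tasks": False}
print(missing_settings(observed, custom_role=True))
# ['Local tasks', 'Local code execution']
```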

Research sites, SSH, the Reviewer, and interactive viewers work as they do for [organizations with zero data retention](#organizations-with-zero-data-retention).

## Compliance API coverage

On Enterprise plans with the [Compliance API](https://platform.claude.com/docs/en/manage-claude/compliance-api) turned on, your organization can retrieve members' Claude Science chats through the same [chat endpoints](https://platform.claude.com/docs/en/manage-claude/compliance-content-data#retrieve-chats-and-messages) as other chats in Claude. If your export pulls only sessions from the standalone Claude Science desktop app, add the chat endpoints so it also includes Claude Science chats from Claude.

For what these endpoints leave out, see [What chat messages do not return](https://platform.claude.com/docs/en/manage-claude/compliance-content-data#what-chat-messages-do-not-return). For Cowork sessions, see [Retrieve session transcripts](https://platform.claude.com/docs/en/manage-claude/compliance-sessions).
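
An export job can guard against silently skipping a source. This minimal sketch merges several sources into one JSON Lines stream and stops if chats are missing. It doesn't call the Compliance API: the source names, fetch functions, and record fields are hypothetical stand-ins for your own client code.

```python
import io
import json
from collections.abc import Callable, Iterable
from typing import TextIO

Fetcher = Callable[[], Iterable[dict]]


def export_records(sources: dict[str, Fetcher], out: TextIO) -> int:
    """Write one JSON object per line and return the number of records."""
    if "chats" not in sources:
        raise ValueError("Export omits chats, so it would miss Claude Science chats")
    count = 0
    for source, fetch in sources.items():
        for record in fetch():
            # Tag each record so reviewers can tell where it came from.
            out.write(json.dumps({"source": source, "record": record}) + "\n")
            count += 1
    return count


# Hypothetical stubs. Replace them with calls to the documented endpoints.
sources = {
    "standalone_sessions": lambda: [{"id": "example-session"}],
    "chats": lambda: [{"id": "example-chat"}],
}

buffer = io.StringIO()
print(export_records(sources, buffer))  # 2
```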

## Check Claude's work

Claude can make mistakes. Check results before you rely on them in research, publication, or decisions. To see how a number or figure was made, ask Claude. After Claude has run code with Claude Science, you can have it check its work: run the Reviewer from the chat's activity panel, or turn on [auto-review](/docs/claude-science-in-claude/core-concepts#auto-review). Auto-review draws down your usage faster.
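
You can also recompute a reported number yourself from the raw data. This minimal sketch checks a reported mean, allowing for rounding to the number of decimals shown. The measurements, the reported values, and the `matches_reported_mean` function are all made up for illustration.

```python
from statistics import fmean


def matches_reported_mean(values: list[float], reported: float, decimals: int) -> bool:
    # Rounding can move a value by up to half a unit in the last decimal shown.
    tolerance = 0.5 * 10 ** -decimals
    return abs(fmean(values) - reported) <= tolerance


# Made-up measurements with a mean of 4.2.
measurements = [4.1, 3.9, 4.3, 4.5]
print(matches_reported_mean(measurements, reported=4.2, decimals=1))  # True
print(matches_reported_mean(measurements, reported=4.4, decimals=1))  # False
```

A match confirms the arithmetic only. It doesn't show that the data was cleaned correctly or that the mean was the right statistic.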

Claude Science is a research tool and isn't intended for clinical or diagnostic use.

## Next steps

* [Get started with Claude Science](/docs/claude-science-in-claude/get-started)
* [Open Claude Science](https://claude.ai/science)
* [Compare Claude Science with the old desktop app](/docs/claude-science-in-claude/whats-different-in-claude)