# Tools and environments in Claude Science
Source: https://claude.com/docs/claude-science-in-claude/tools-and-environments

See which languages and packages Claude Science has, and what happens to data Claude has loaded.

> [!NOTE]
>
> **Claude Science has moved into Claude.** The standalone Claude Science desktop app has closed, and Claude Science is now available to [turn on in Claude](/docs/claude-science-in-claude/overview#turn-on-claude-science). If you used the app before, [add your work to Claude](https://claude.ai/move-claude-science) or see the [migration FAQ](/docs/claude-science/migration-faq).

With Claude Science, Claude runs code in Anthropic's cloud by default, or on [your own compute](/docs/claude-science-in-claude/your-own-compute): your computer, or a server, lab machine, or cluster that you connect.

## Languages and packages

Claude writes and runs Python code, R code, and shell commands. In the cloud, NumPy, pandas, SciPy, Matplotlib, and other common scientific packages are ready to use. To check for a package, ask Claude in a chat. To use R or install more packages, turn on **Use the internet while making files** (in some accounts, **Allow network egress**). On Team and Enterprise plans, an Owner controls this setting.
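
A package check can be as small as the sketch below, which reports whether each package is importable and which version is installed. The `package_status` helper is hypothetical, and it assumes a package's import name matches the name it was installed under.

```python
from importlib import metadata, util


def package_status(name):
    """Hypothetical helper: return a version, "installed", or None if missing."""
    # find_spec looks for a top-level module without importing it.
    if util.find_spec(name) is None:
        return None
    try:
        # Assumption: the import name matches the installed distribution name.
        return metadata.version(name)
    except metadata.PackageNotFoundError:
        # Importable, but no version metadata exists under this name.
        return "installed"


for name in ("numpy", "pandas", "scipy", "matplotlib"):
    print(f"{name}: {package_status(name) or 'not installed'}")
```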

On your own computer, Claude can use Python and R with common packages. R downloads the first time you use it, and Claude can install other Python, conda, CRAN, and Bioconductor packages your task needs. Bioconductor data packages, such as GO.db, don't work on your own computer yet. Code on your computer can download packages when **Use the internet while making files** is on.

To let code in the [virtual machine](/docs/claude-science-in-claude/your-own-compute#on-your-own-computer) reach another website, add the site in [**Settings > Capabilities**](https://claude.ai/settings/capabilities), then start a new chat. On Team and Enterprise plans, an Owner adds it in [**Organization settings > Capabilities**](https://claude.ai/admin-settings/capabilities). Adding sites needs Claude desktop app version 19.9903.1 or later. In a chat, **Any website** and **All domains** let the virtual machine reach only package sites, so list the sites you need instead. In a Cowork task, those two options open other sites too.
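
To work out which sites to list, one option is to collect the host names from the URLs your code downloads. In this minimal sketch, the `hosts_to_allow` helper and the URLs are hypothetical.

```python
from urllib.parse import urlsplit


def hosts_to_allow(urls):
    """Hypothetical helper: return the unique host names in a list of URLs."""
    hosts = {urlsplit(url).hostname for url in urls}
    # hostname is None for entries that have no host part.
    return sorted(host for host in hosts if host)


# Hypothetical URLs that an analysis script might download from.
urls = [
    "https://data.example.org/genomes/sample.fa.gz",
    "https://data.example.org/genomes/index.tsv",
    "https://api.example.net:8443/v1/records",
]
print(hosts_to_allow(urls))  # ['api.example.net', 'data.example.org']
```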

If you [run code directly on Windows](/docs/claude-science-in-claude/your-own-compute#run-code-directly-on-windows), Claude can run R scripts with the R you've installed. In this mode, conda packages and Claude Science's built-in R don't work yet, and malicious code could reach other websites.
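
One way to run a script with an installed copy of R is to find `Rscript` and call it as a subprocess. This sketch assumes `Rscript` is on your `PATH`; both helpers are hypothetical and may not match how Claude finds R.

```python
import shutil
import subprocess


def r_command(script, search_path=None):
    """Hypothetical helper: build the command that runs an R script."""
    # Assumption: Rscript is on PATH, or in search_path if you pass one.
    rscript = shutil.which("Rscript", path=search_path)
    if rscript is None:
        raise FileNotFoundError("Rscript not found; check your R installation")
    return [rscript, script]


def run_r_script(script):
    """Hypothetical helper: run the script and return what it printed."""
    # check=True raises CalledProcessError if R exits with an error status.
    result = subprocess.run(
        r_command(script), capture_output=True, text=True, check=True
    )
    return result.stdout
```

For example, `run_r_script("analysis.R")` would run a hypothetical `analysis.R` in the current folder.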

Claude Science doesn't work in Incognito chats.

## Use a package mirror

In the [virtual machine on your own computer](/docs/claude-science-in-claude/your-own-compute#on-your-own-computer), Claude can install Python and conda packages from your organization's mirror. This needs Claude desktop app version 19.9903.1 or later. For a mirror whose name ends in `.lan`, `.internal`, `.local`, or `.home.arpa`, or points to a private network address, use version 19.28495 or later. With version 19.39161 or later, code you [run directly on Windows](/docs/claude-science-in-claude/your-own-compute#run-code-directly-on-windows) can use a Python mirror that needs no login.
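
The version rules for the virtual machine can be sketched as a small check. The helpers and host names are hypothetical.

```python
PRIVATE_SUFFIXES = (".lan", ".internal", ".local", ".home.arpa")


def parse_version(text):
    # Split into integers, so 19.28495 sorts after 19.9903.1.
    return tuple(int(part) for part in text.split("."))


def required_version(host, private_address=False):
    """Hypothetical helper: minimum app version for a mirror in the virtual machine."""
    private_name = host.lower().endswith(PRIVATE_SUFFIXES)
    # Pass private_address=True if the mirror points to a private network address.
    return "19.28495" if private_name or private_address else "19.9903.1"


def mirror_supported(app_version, host, private_address=False):
    """Hypothetical helper: True if the app version meets the minimum."""
    return parse_version(app_version) >= parse_version(required_version(host, private_address))


# Hypothetical hosts and app version.
print(mirror_supported("19.10000", "mirror.example.com"))  # True
print(mirror_supported("19.10000", "pkgs.lab.internal"))  # False
```

Comparing the versions as plain text would put 19.9903.1 after 19.28495, which is why the sketch splits them into integers.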

> [!NOTE]
>
> In HIPAA organizations, Claude doesn't use the mirror in the virtual machine. With **Domain allowlist** set to **Package managers only**, packages there come from public sites such as PyPI.

1. Save the mirror's addresses:
   * **Pro, Max, and Ultra**: in the Claude desktop app, go to [**Science**](https://claude.ai/desktop/science) in the sidebar and fill in **Package mirror** under **Your computer**. If your sidebar doesn't show **Science**, look in **Settings > Capabilities**.
   * **Team and Enterprise**: an Owner goes to [**Organization settings > Capabilities**](https://claude.ai/admin-settings/capabilities) and, under **Code execution**, selects **Add** next to **Organization package mirrors**.
2. In **Settings > Capabilities**, turn on **Use the internet while making files** (in some accounts, **Allow network egress**). If allowed sites are set to **None**, add the mirror's host. On Team and Enterprise plans, an Owner does this in [**Organization settings > Capabilities**](https://claude.ai/admin-settings/capabilities).
3. If the mirror needs a login, each person adds their own:
   * **In the app**: in the Claude desktop app, go to [**Science**](https://claude.ai/desktop/science) in the sidebar. If your sidebar doesn't show **Science**, look in **Settings > Capabilities**. Under **Package mirror**, select **Add** next to **Your login**, and save your username and password or token.
   * **In a file**: add the line `machine MIRROR_HOST login USERNAME password TOKEN` to `.claude-science/conda/.netrc` in your home folder. Create the file if needed, and make it readable only by you.
4. Restart the Claude desktop app on each computer.
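
The file option in step 3 can be scripted. This minimal sketch appends the login line and restricts the file to its owner. The `save_mirror_login` helper and the login values are hypothetical, and it assumes macOS or Linux file permissions.

```python
import netrc
import os
import tempfile
from pathlib import Path


def save_mirror_login(home, host, username, token):
    """Hypothetical helper: append a mirror login to the .netrc file."""
    path = Path(home) / ".claude-science" / "conda" / ".netrc"
    path.parent.mkdir(parents=True, exist_ok=True)
    # Start on a new line if the existing file doesn't end with one.
    existing = path.read_bytes() if path.exists() else b""
    prefix = "\n" if existing and not existing.endswith(b"\n") else ""
    # Create the file with owner-only access so the token is never world-readable.
    fd = os.open(path, os.O_WRONLY | os.O_CREAT | os.O_APPEND, 0o600)
    with os.fdopen(fd, "a") as handle:
        handle.write(f"{prefix}machine {host} login {username} password {token}\n")
    # Assumption: POSIX permissions. This also tightens a file that already existed.
    os.chmod(path, 0o600)
    return path


# Demo with hypothetical values in a temporary folder; use Path.home() for real.
with tempfile.TemporaryDirectory() as demo_home:
    saved = save_mirror_login(demo_home, "mirror.example.com", "ada", "demo-token")
    login, _, password = netrc.netrc(str(saved)).authenticators("mirror.example.com")
    print(login)  # ada
```

On Windows, `os.chmod` only changes the read-only flag, so restrict the file through its security settings instead.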

In the virtual machine, installs fail when the saved mirror can't be reached, for example when you're off your organization's VPN.
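
When an install fails, a quick connection test can show whether the mirror is reachable. The `mirror_reachable` helper below is a hypothetical sketch. It assumes a direct connection with no proxy, and it doesn't check your login.

```python
import socket
from urllib.parse import urlsplit


def mirror_reachable(url, timeout=3.0):
    """Hypothetical helper: True if a TCP connection to the mirror succeeds."""
    parts = urlsplit(url)
    # Use the URL's port if it has one, otherwise the default for the scheme.
    port = parts.port or (443 if parts.scheme == "https" else 80)
    try:
        # Assumption: the mirror is reached directly, not through a proxy.
        with socket.create_connection((parts.hostname, port), timeout=timeout):
            return True
    except OSError:
        # Covers DNS failures, refused connections, and timeouts.
        return False
```

For example, `mirror_reachable("https://mirror.example.com/simple")` with your own mirror's address would likely return `False` when the mirror is only available on the VPN and you're off it.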

On a [server, lab machine, or cluster](/docs/claude-science-in-claude/your-own-compute#on-a-server-lab-machine-or-cluster), Claude installs from the HTTPS mirror named in that machine's `PIP_INDEX_URL`, `pip.conf`, or `.condarc`. If the mirror needs a login, add it to `.netrc` in your home folder there.
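
To see which HTTPS mirrors a machine names, you could read those three places yourself. This sketch uses a hypothetical `named_mirrors` helper, assumes the per-user Linux locations for `pip.conf` and `.condarc`, and makes no claim about which source Claude prefers.

```python
import configparser
import os
import re
from pathlib import Path


def named_mirrors(home, env):
    """Hypothetical helper: map each source to the HTTPS URLs it names."""
    home = Path(home)
    found = {"PIP_INDEX_URL": [], "pip.conf": [], ".condarc": []}
    if env.get("PIP_INDEX_URL"):
        found["PIP_INDEX_URL"].append(env["PIP_INDEX_URL"])
    # Assumption: only the per-user pip.conf locations are checked.
    for conf in (home / ".config" / "pip" / "pip.conf", home / ".pip" / "pip.conf"):
        parser = configparser.ConfigParser(interpolation=None)
        parser.read(conf)  # Skips files that don't exist.
        url = parser.get("global", "index-url", fallback=None)
        if url:
            found["pip.conf"].append(url)
    condarc = home / ".condarc"
    if condarc.is_file():
        # Assumption: a text search for URLs is enough; this doesn't parse YAML.
        found[".condarc"] = re.findall(r"https?://[^\s\"',\]]+", condarc.read_text())
    # Keep HTTPS addresses only.
    return {
        source: [url for url in urls if url.startswith("https://")]
        for source, urls in found.items()
    }


print(named_mirrors(Path.home(), os.environ))
```

URLs in these files can contain credentials, so review the output before you share it.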

If a machine you [connect with remote control](/docs/claude-science-in-claude/your-own-compute#connect-with-remote-control) has no mirror of its own, it can use the mirror an Owner saved. When you connect, the terminal names the mirror and shows where to save your login. Packages may still come from public sites, for example if the machine's own mirror isn't reachable when Claude Science starts.
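
One reading of these rules is sketched below. The `likely_source` helper and its parameters are hypothetical. Other cases may also lead to public sites.

```python
def likely_source(own_mirror, owner_mirror, own_reachable_at_start=True):
    """Hypothetical helper: guess where a remote-controlled machine gets packages."""
    if own_mirror:
        # Packages may come from public sites if the own mirror isn't reachable at start.
        return own_mirror if own_reachable_at_start else "possibly public sites"
    # With no mirror of its own, the machine can use the one an Owner saved.
    return owner_mirror


# Hypothetical mirror addresses.
print(likely_source(None, "https://org.example.com"))  # https://org.example.com
print(likely_source("https://lab.example.com", None, False))  # possibly public sites
```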

## Data between steps

While Claude works, your data stays loaded from one step to the next. Build on earlier results or try new ideas without waiting for large files to load again. When a chat is idle, data loaded in memory may be cleared, and Claude can load it again. Data stays loaded longer when code runs on your own computer.
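
Code can allow for both cases by reusing data that's still in memory and loading it again only when it's gone. In this minimal sketch, the `load_once` helper, the `loaded` cache, and the sample data are hypothetical.

```python
# setdefault keeps an existing cache if one is still in memory.
loaded = globals().setdefault("loaded", {})


def load_once(name, loader):
    """Hypothetical helper: call loader only if name isn't already in memory."""
    if name not in loaded:
        loaded[name] = loader()
    return loaded[name]


reads = []


def read_counts():
    # Stand-in for reading a large file; records each time it runs.
    reads.append("counts")
    return [3, 5, 8]


load_once("counts", read_counts)  # First step: reads the data.
load_once("counts", read_counts)  # Later step: reuses it.
loaded.clear()  # Simulates memory being cleared while the chat is idle.
counts = load_once("counts", read_counts)  # Reads the data again.
print(len(reads))  # 2
```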