# Troubleshoot Claude Science
Source: https://claude.com/docs/claude-science-in-claude/troubleshooting

Fix problems with finding, adding, or using Claude Science, and see how to contact support.

> [!NOTE]
>
> **Claude Science has moved into Claude.** The standalone Claude Science desktop app has closed, and Claude Science is now available to [turn on in Claude](/docs/claude-science-in-claude/overview#turn-on-claude-science). If you used the app before, [add your work to Claude](https://claude.ai/move-claude-science) or see the [migration FAQ](/docs/claude-science/migration-faq).

If Claude Science isn't working, find the section that matches your problem and try its fixes.

## When your projects from the Claude Science desktop app are missing

Projects from the Claude Science desktop app stay on the computer or server where you used the app, and appear in Claude only after you [add them](https://claude.ai/move-claude-science). See [Get your work after app access ends](/docs/claude-science/migration-faq#get-your-work-after-app-access-ends).

## When Claude can't find the code for a figure you moved

If you added your work from the Claude Science desktop app on or before December 16, 2026, some figures may be missing their scripts. You can add the missing scripts unless you've since shared, upgraded, or archived the project. Quit the Claude Science app, reload [claude.ai/move-claude-science](https://claude.ai/move-claude-science), and add your work again. Then start a new chat in the project and ask Claude to use the figure's saved script in "How this was made - more.txt".

## When you can't find the Claude Science plugin

Try these in the Claude desktop app or on claude.ai:

* Reload the page. In the Claude desktop app, select **View > Reload**. Also reload after you turn on Claude Science in a browser.
* On a Pro, Max, or Ultra plan, go to [claude.ai/science](https://claude.ai/science) or, in the Claude desktop app, to **Settings > Capabilities > Claude Science**.
* Check that you're signed in to the account you want.

Claude Science needs a paid Claude plan. On a Team or Enterprise plan, ask an Owner whether Claude Science is on for your organization. Claude Science is in beta and isn't available to some Team and Enterprise organizations yet.

## When adding the plugins doesn't work

Find what Claude shows you:

* **The setup window doesn't open, or a notice says that Claude Science couldn't be turned on**: reload the page and try again.
* **Some plugins couldn't be added**: go to [claude.ai/science](https://claude.ai/science) to check which plugins are on.
* **A plugin can't currently be added here**: open Claude on your computer.
* **Claude Science needs to be set up first**: reload the page. Then add Claude Science at [claude.ai/science](https://claude.ai/science).

## When Claude doesn't use the plugins

Claude decides when to use the plugins. If it answers without them, try these:

* Name Claude Science in your message: "Use Claude Science to compare these two groups."
* If you added the **Claude Science** plugin, ask for it in a new chat. If you see **Science** when you select **+** in the message box, select it before you send your first message.
* Start a new chat that isn't Incognito, because Claude can't create files or run code in an Incognito chat. This fix also applies if Claude says that some of Claude Science isn't available in the chat.
* In the [new version of projects (beta)](https://support.claude.com/en/articles/9517075-what-are-projects#h_e9fb2a161e), Claude Science doesn't work in shared projects yet. Use a project that's private to you, or start a new chat outside the project.
* On a Pro, Max, or Ultra plan, check that **Create and edit files** is on in **Settings > Capabilities**. In some accounts, it's called **Code execution and file creation**. On Team and Enterprise plans, an Owner controls this setting.

## When Claude can't reach a website or database

If a lookup, such as one that needs your saved API key, fails in the [new version of projects (beta)](https://support.claude.com/en/articles/9517075-what-are-projects#h_e9fb2a161e), start a new chat outside the project.

> [!NOTE]
>
> If the code runs on a machine you connected, see [Let code reach more websites](/docs/claude-science-in-claude/your-own-compute#let-code-reach-more-websites).

Some plugins look things up on public websites. If Claude can't reach a site that a plugin covers, add that plugin. On Team and Enterprise plans, an Owner may need to add it first. [Connectors and skills](/docs/claude-science-in-claude/connectors-and-skills) shows what each one covers.

If Claude can't search OpenAlex for papers, its site (`api.openalex.org`) may be [waiting to be allowed](/docs/claude-science-in-claude/connectors-and-skills#allow-a-new-site-from-a-plugin-update).

On a Pro, Max, or Ultra plan, also check these in [**Settings > Capabilities**](https://claude.ai/settings/capabilities):

* **Use the internet while making files** (in some accounts, **Allow network egress**) is on.
* **Allow plugin-listed web requests** is on.
* No new plugin site is waiting for you to allow it. If you see a notice about new resources, [allow the new sites](/docs/claude-science-in-claude/connectors-and-skills#allow-a-new-site-from-a-plugin-update).

On Team and Enterprise plans, ask an Owner to check that the **Allow network egress** and **Allow plugin-listed web requests** toggles are on in [**Organization settings > Capabilities**](https://claude.ai/admin-settings/capabilities). If a plugin update added the site, an Owner may need to [allow it](/docs/claude-science-in-claude/connectors-and-skills#allow-a-new-site-from-a-plugin-update) there too. Searching scientific databases and other websites may not be available for your organization.

To let Claude reach a site that no plugin covers, look for allowed websites or allowed domains in **Settings > Capabilities** on a Pro, Max, or Ultra plan. On Team and Enterprise plans, ask an Owner.

After you change a setting, ask again. If Claude still can't reach the site, wait a few minutes and start a new chat. Network settings from the Claude Science desktop app don't apply in Claude automatically.

## When R shows an SSL connect error

If R on [your own compute](/docs/claude-science-in-claude/your-own-compute) fails with `SSL connect error`, the site may use outdated encryption that its admin needs to update. Until then, ask Claude to download the file with R's `curl` package, with `ssl_cipher_list` and `ssl_ec_curves` set to `"DEFAULT"`.
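
As a minimal sketch of what that download can look like, the shell function here runs R's `curl` package with both options set. It assumes that `Rscript` is on your path, that the `curl` package is installed, and that its libcurl is 7.73.0 or later, which `ssl_ec_curves` needs. The function name is hypothetical, and Claude may write the download differently.

```shell
# Hypothetical helper: download a URL with R's curl package.
# Assumes Rscript, the curl package, and libcurl 7.73.0 or later.
# Usage: download_default_tls URL DESTINATION
download_default_tls() {
  # The URL and destination reach R as trailing arguments.
  # The handle sets the cipher list and EC curves to "DEFAULT".
  Rscript \
    -e 'args <- commandArgs(trailingOnly = TRUE)' \
    -e 'h <- curl::new_handle(ssl_cipher_list = "DEFAULT", ssl_ec_curves = "DEFAULT")' \
    -e 'curl::curl_download(args[1], args[2], handle = h)' \
    "$1" "$2"
}
```

For example, `download_default_tls https://example.org/data.csv data.csv` uses a placeholder URL. The settings apply only to this one handle, and certificate checks stay on.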

## When a service needs an API key

[Save an API key](/docs/claude-science-in-claude/connectors-and-skills#save-an-api-key-for-a-site) for a site listed in **Settings > Capabilities > Credentials**. Add the key there or on the card under Claude's reply, and keep it out of your messages.

* **The site didn't accept your saved key**: the key may have expired, or may not allow what Claude asked for. Select **Replace key** and paste a new one.
* **Claude didn't use your saved key**: start a new chat that isn't shared, isn't connected to your own compute, and isn't in the new version of projects (beta). In **Settings > Capabilities**, check that **Allow plugin-listed web requests** is on, and remove the site from your allowed websites. On Team and Enterprise plans, an Owner controls both settings. If **Credentials** shows **Needs update** next to the site, save the key again.
* **The site isn't listed**: add or turn on the plugin that covers the site. [Allow the site](/docs/claude-science-in-claude/connectors-and-skills#allow-a-new-site-from-a-plugin-update) if it's waiting after a plugin update, and remove the site from your allowed websites. On Team and Enterprise plans, an Owner does both. If no plugin lists the site, you can't save a key for it. Some services let you sign in through a connector instead.
* **Your organization doesn't allow API keys for plugins**: ask an Owner to turn on the **API keys for plugins** toggle in [**Organization settings > Capabilities**](https://claude.ai/admin-settings/capabilities).

Use a connector when the service has one, because it doesn't put a key where code can read it. If there's no connector and you accept the risk, Claude can use an API key from a file on [your own compute](/docs/claude-science-in-claude/your-own-compute). Claude asks first, then tells you how to save the key.

> [!WARNING]
>
> Keeping a key in a file isn't recommended. Any code that can read the file, including a malicious package, could send your key to any site it can reach. Use a key with limited access that you can revoke, and never paste it into the chat.
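
If you do keep a key in a file, follow the steps Claude gives you. As a rough sketch of one precaution, assuming a Linux or macOS shell, this hypothetical helper saves the key so that other accounts on the machine can't read it. The function name and the file path are assumptions.

```shell
# Hypothetical helper: save standard input to a file only your user can read.
# Usage: save_key PATH
save_key() {
  key_file="$1"
  mkdir -p "$(dirname "$key_file")" || return 1
  # Remove any old copy so the new file doesn't inherit its permissions.
  rm -f "$key_file"
  # umask 077 creates the file with no group or other access.
  (umask 077 && cat > "$key_file") || return 1
  chmod 600 "$key_file"
}
```

For example, run `save_key ~/.config/my-project/service.key` (a placeholder path), paste the key, press Enter, and then press Ctrl+D. Reading from standard input keeps the key out of your shell history. File permissions don't stop code that runs as your user, so the risk in the warning still applies.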

## When code doesn't run on your computer

If Claude can't run code on your own computer, look for a notice above the message box:

* **Can't reach**, followed by your computer's name: check that the computer is awake and online, with the Claude desktop app open. A VPN or firewall can also block the connection. Then select **Try again**.
* **Code can't run on this computer yet**, in the desktop app: select **See how to fix**. Depending on the cause, reinstall the app, update your operating system, or, on Windows, turn on **Virtual Machine Platform** in **Windows Features** and restart your computer. Code runs in the cloud until you fix it, if your organization allows that.

If the desktop app asks whether Claude can use your computer, select **Allow for 30 days** to run code there. If you declined earlier, turn on **Allow Claude access to this computer** in **Settings > Desktop app**.

If you don't see a notice, check the [setup steps for your computer](/docs/claude-science-in-claude/your-own-compute#on-your-own-computer) and the [settings for Team and Enterprise plans](/docs/claude-science-in-claude/your-own-compute#team-and-enterprise-plans).

## When code runs out of memory

If code in the virtual machine on your own computer fails with **Out of memory** or `failed: oom`, [raise the memory limit](/docs/claude-science-in-claude/your-own-compute#on-your-own-computer), then ask Claude to try again.

If the desktop app shows **This analysis ran out of memory**, select the button that raises the limit, such as **Raise limit to 12 GB**, and follow the steps. Applying the new limit stops any running jobs.

## When your server, lab machine, or cluster doesn't connect

Try these fixes for [your own compute](/docs/claude-science-in-claude/your-own-compute#on-a-server-lab-machine-or-cluster):

* **The machine isn't in the list, or stops responding**: run the **Add compute** command on it again. Check that you signed in there with the same Claude account and organization. Signing out of Claude Code doesn't change the account, so to switch accounts, add `--switch-account` to the end of the **Add compute** command.
* **Claude says the chat can't use the machine**: start a new chat on [claude.ai](https://claude.ai) in your browser.
* **You're connecting Windows Subsystem for Linux (WSL)**: run the **Add compute** command in the Ubuntu terminal, and leave it open. If that doesn't work, [connect over SSH](/docs/claude-science-in-claude/your-own-compute#connect-to-wsl-on-windows) instead. For smaller jobs, use the [virtual machine on your PC](/docs/claude-science-in-claude/your-own-compute#on-your-own-computer).
* **You need `sudo` and don't have it**: ask the machine's admin to run the line shown in the terminal. It installs bubblewrap, which sandboxes Claude's code. Then run the **Add compute** command again.
* **The machine is behind a firewall**: allow outbound HTTPS to `api.anthropic.com`, `platform.claude.com`, `claude.ai`, and `downloads.claude.ai`. To install packages, also allow `pypi.org`, `files.pythonhosted.org`, `conda.anaconda.org`, `cran.r-project.org`, `github.com`, and `*.githubusercontent.com`. If the firewall can't allow these sites, [connect over SSH](/docs/claude-science-in-claude/your-own-compute#connect-over-ssh) instead.
* **Your cluster doesn't let programs keep running on the login node**: start a job with `srun --pty bash -l`, and run the **Add compute** command there. The compute node needs internet access, and the connection ends when the job does.
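
To find which of the firewall sites a machine can't reach, you could run a check like this minimal sketch. It assumes that `curl` is installed. The function names are hypothetical, and `raw.githubusercontent.com` is an assumed stand-in for `*.githubusercontent.com`, because a wildcard can't be tested directly.

```shell
# Hypothetical helper: report whether an HTTPS request to a host completes.
# Any HTTP response counts, including 403 or 404, because --fail isn't set.
check_host() {
  if curl --silent --output /dev/null --max-time 10 "https://$1/"; then
    echo "reachable $1"
  else
    echo "unreachable $1"
  fi
}

# Hypothetical helper: check the connection sites, then the package sites.
# raw.githubusercontent.com is an assumed stand-in for *.githubusercontent.com.
check_hosts() {
  for host in \
    api.anthropic.com platform.claude.com claude.ai downloads.claude.ai \
    pypi.org files.pythonhosted.org conda.anaconda.org cran.r-project.org \
    github.com raw.githubusercontent.com
  do
    check_host "$host"
  done
}
```

Run `check_hosts` on the machine you want to connect. On a cluster, run it inside the `srun --pty bash -l` job, because a compute node can have different network access than the login node. A proxy that answers with its own block page can still show as reachable, so treat the result as a first check.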

## When a Python package doesn't install

Some Python installs in Claude Science skip PyPI releases that are less than seven days old, in case a release was hijacked. You may get an earlier version, or the install may fail.

* **You need a release from the last seven days**: if you trust the release, ask Claude to install that exact version without waiting.
* **`pip` says an index `does not provide upload-time metadata`**: `pip` can't check the age of that index's releases. Ask Claude to retry the install.
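
To see whether a release falls inside the seven-day window, you could look up its upload time. This minimal sketch assumes that `curl` is installed and uses PyPI's JSON API, which reports an `upload_time_iso_8601` value for each file. The function name is hypothetical, and this isn't necessarily how Claude Science checks a release's age.

```shell
# Hypothetical helper: print the most recent upload time (UTC) for one release.
# Usage: newest_upload PACKAGE VERSION
newest_upload() {
  # Extract each timestamp; ISO 8601 strings sort in time order.
  curl --silent --fail "https://pypi.org/pypi/$1/$2/json" |
    grep -o '"upload_time_iso_8601": *"[^"]*"' |
    cut -d '"' -f 4 |
    sort |
    tail -n 1
}
```

Run `newest_upload PACKAGE VERSION` with your own values, and compare the result with today's date. Empty output suggests that the release doesn't exist, has no files, or PyPI isn't reachable.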

## When a clone, install, or workflow fails on a Mac

With **Run directly on this Mac** or remote control, code runs in a [sandbox](/docs/claude-science-in-claude/your-own-compute#on-your-own-computer). To help protect your Mac, the sandbox blocks some file names that Mac apps use. If code fails with `Operation not permitted`, try these fixes:

* **`git clone` stops at a Mac app in the repository**: ask Claude to get the rest of the repository without the app.
* **`pip` can't install a package, such as PySide6**: ask Claude to add it with its packages tool.
* **Snakemake fails**: use a project folder whose name doesn't end in `.app`. If the workflow has a `resources` folder, change `shadow: "shallow"` to `shadow: "full"`.
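
One way to get a repository without its Mac app is a Git sparse checkout. This is a minimal sketch, assuming Git 2.35 or later and assuming that the blocked paths end in `.app`. The function name is hypothetical, and Claude may use another approach.

```shell
# Hypothetical helper: clone a repository but skip paths that end in .app.
# Assumes Git 2.35 or later for "sparse-checkout set --no-cone".
# Usage: clone_without_apps URL FOLDER
clone_without_apps() {
  # Fetch the history without writing any files to the working tree.
  git clone --no-checkout "$1" "$2" || return 1
  # Include everything, then exclude names that end in .app at any depth.
  git -C "$2" sparse-checkout set --no-cone '/*' '!*.app' || return 1
  # Write the remaining files.
  git -C "$2" checkout
}
```

The app stays in the Git history, so nothing is deleted from the repository. If the sandbox blocks a different name, add another exclusion pattern for it.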

## When a figure or table doesn't open

If a figure, table, or other preview stays blank or won't open, your network, VPN, or security software may be blocking `*.claudeusercontent.com`, which Claude uses to show previews. Ask your IT team to allow it, or try another network.

## When Claude asks for approval often

To have Claude ask less often, select **Auto** in the permission setting in the message box. Claude then keeps working without stopping to ask about each step, and [automated safety checks](https://support.claude.com/en/articles/13345190-get-started-with-claude-cowork#h_c274f6c9b5) run before it takes most actions. If your message box shows separate **Chat** and **Cowork** options, you don't have this setting yet. For details, see [Claude Cowork and chat are one Claude](https://support.claude.com/en/articles/16761823).

If you have a custom role on an Enterprise plan and a connector's approval prompt doesn't offer **Always allow**, ask an Owner to set that connector to **Always allow** for your role in [**Organization settings > Roles**](https://claude.ai/admin-settings/roles).

## When a message is flagged

If Claude switches models or pauses during a conversation, these Help Center articles say which kinds of requests can be flagged and what happens next:

* [Why Claude switched models in your conversation with Opus models](https://support.claude.com/en/articles/16049681)
* [Why Claude switched models in your conversation with Sonnet models](https://support.claude.com/en/articles/17161993)
* [Why Claude switched models in your conversation with Fable models](https://support.claude.com/en/articles/15363606)

If your organization is in the [Life Sciences Verification Program](https://support.claude.com/en/articles/16975617) (beta) and your admin has assigned you more than one use case, check that the selected use case matches your work. See [how to check or switch your use case](https://support.claude.com/en/articles/16975617).

## Get help

If none of these fixes solve your problem, [contact support](https://support.claude.com/en/articles/9015913). Include what you asked and what Claude showed.