# How Claude Science compares with the old Claude Science desktop app
Source: https://claude.com/docs/claude-science-in-claude/whats-different-in-claude

Compare Claude Science with the old Claude Science desktop app: how you set up each one and where code runs.

> [!NOTE]
>
> **Claude Science has moved into Claude.** The standalone Claude Science desktop app has closed, and Claude Science is now available to [turn on in Claude](/docs/claude-science-in-claude/overview#turn-on-claude-science). If you used the app before, [add your work to Claude](https://claude.ai/move-claude-science) or see the [migration FAQ](/docs/claude-science/migration-faq).

Claude Science has moved from its own desktop app into Claude. Access to the standalone app ended on December 16, 2026 (January 8, 2027 for Enterprise). If you used the app, this page shows what changes when you work in Claude.

> [!NOTE]
>
> If you're not sure which one you have, see [Find which Claude Science you have](/docs/claude-science-in-claude/find-your-claude-science).

## Setup and features compared

This table compares setup, access, sharing, compute, databases, and review in the closed desktop app and in Claude Science today.

| Area | Claude Science desktop app (closed) | Claude Science (current) |
| - | - | - |
| How you set it up | You installed it on macOS, Windows, or Linux | You turn it on at [claude.ai/science](https://claude.ai/science). On Team and Enterprise plans, an Owner turns it on first in [**Organization settings > Claude Science**](https://claude.ai/admin-settings/claude-science) |
| Where you use it | On the computer or server where it was installed | On the web, desktop, and mobile, with the same chats and projects on each |
| Sharing results | You downloaded files and sent them | You share a link to a result. On Team and Enterprise plans, you can also [share analyses](/docs/claude-science-in-claude/work-with-your-team) with teammates |
| Where code runs | On your computer or a Linux server, and on remote compute you connected | In the cloud by default, or on [your own computer, server, lab machine, or cluster](/docs/claude-science-in-claude/your-own-compute) |
| Scientific databases | Featured connectors, on by default | Skills and connectors in the Claude Science plugins |
| The Reviewer | It ran automatically after responses, except on Pro | You run it from the chat's activity panel, or turn on [auto-review](/docs/claude-science-in-claude/core-concepts#auto-review), which draws down your usage faster |
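
Because code can run in the cloud or on your own compute, it can help to confirm which machine a chat is using. This is a minimal sketch you could ask Claude to run, assuming a Python environment. It uses only the standard library, and `describe_runtime` is a hypothetical helper, not part of Claude Science.

```python
import os
import platform


def describe_runtime():
    """Hypothetical helper: report basic facts about the machine running this code."""
    return {
        "host": platform.node(),              # network name, may be an empty string
        "os": platform.system(),              # for example "Linux", "Darwin", or "Windows"
        "python": platform.python_version(),  # interpreter version
        "cpus": os.cpu_count(),               # None if the count can't be determined
        "working_dir": os.getcwd(),           # where relative paths resolve
    }


# Print one fact per line.
for name, value in describe_runtime().items():
    print(f"{name}: {value}")
```

If the host name matches your computer or cluster, the code is likely running there. A sandbox or container may report a different name, so treat the result as a hint.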

## Alternatives for Claude Science desktop app features

Some Claude Science desktop app features work differently in Claude. For each one, here is what to use instead:

* **Provenance**: open a figure or table and select **Details** to [see the code and packages behind it](/docs/claude-science-in-claude/artifacts#see-how-a-result-was-made).
* **Notebook**: after Claude runs code, select the book icon at the top of the chat to see each step. You can't edit or run code in this view, but you can download the notebook and open it in Jupyter.
* **Persistent kernels**: your data [stays loaded between steps](/docs/claude-science-in-claude/tools-and-environments#data-between-steps). In the cloud, loaded data may be cleared when a chat is idle. To keep it loaded longer, use [your own computer or cluster](/docs/claude-science-in-claude/your-own-compute).
* **Specialists**: if you add your app work to Claude through [claude.ai/move-claude-science](https://claude.ai/move-claude-science), the Specialists you made come over as plugins, unless your organization has HIPAA compliance enabled. To recreate one yourself, make a new [plugin](/docs/plugins/create-with-claude) with the same skills and instructions. Claude uses those skills and instructions when they match the task or when you pick a skill.
* **Context usage**: after Claude summarizes earlier messages in a long chat, select **Compacted conversation** to see how full the context window is.
* **SSH hosts**: [connect each server or cluster again](/docs/claude-science-in-claude/your-own-compute#on-a-server-lab-machine-or-cluster) with remote control (recommended) or [over SSH from the Claude desktop app](/docs/claude-science-in-claude/your-own-compute#connect-over-ssh) with your existing key. With remote control, code runs in a [sandbox](/docs/claude-science-in-claude/your-own-compute#turn-off-the-sandbox) by default. Over SSH, shell commands run without one.
* **Modal**: connections don't come over. A new [plugin](https://claude.ai/directory/modal) for Modal is available in the Claude Directory. You keep your Modal account, images, and data.
* **BioNeMo NIM**: connections don't come over. A new [plugin](https://claude.ai/directory/plugins/ccda11ff-a89f-4ea5-978a-c4d053db6028@anthropic-plugin-directory) for NVIDIA BioNeMo NIM is available in the Claude Directory.
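
For the **Notebook** item, you may want to read the downloaded code before you run it in Jupyter. This is a minimal sketch, assuming the download is a standard `.ipynb` file in nbformat 4 JSON. The `code_cells` helper, the file name, and the sample cells are hypothetical.

```python
import json
import tempfile
from pathlib import Path


def code_cells(path):
    """Hypothetical helper: return the source of each code cell, in order."""
    # Assumption: the file is nbformat 4 JSON with a top-level "cells" list.
    notebook = json.loads(Path(path).read_text(encoding="utf-8"))
    # "source" may be one string or a list of lines; join handles both.
    return [
        "".join(cell["source"])
        for cell in notebook["cells"]
        if cell["cell_type"] == "code"
    ]


# Hypothetical stand-in for a downloaded notebook, trimmed to the fields used here.
sample = {
    "cells": [
        {"cell_type": "markdown", "source": ["Load the data"]},
        {"cell_type": "code", "source": ["x = 1\n", "y = 2"]},
        {"cell_type": "code", "source": "print(x + y)"},
    ]
}

with tempfile.TemporaryDirectory() as folder:
    notebook_path = Path(folder) / "analysis.ipynb"  # hypothetical file name
    notebook_path.write_text(json.dumps(sample), encoding="utf-8")
    steps = code_cells(notebook_path)

for number, source in enumerate(steps, start=1):
    print(f"Step {number}:\n{source}\n")
```

The sketch only reads the file. It doesn't run any of the cells.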
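
For the **Persistent kernels** item, one common way to recover when loaded data is cleared is to save slow results to a file and reload them. This is a minimal sketch of that cache pattern, assuming the result can be stored as JSON and that the file location outlasts the idle period, which you should check for your environment. `load_or_compute`, `slow_step`, and the file name are hypothetical.

```python
import json
import tempfile
from pathlib import Path


def load_or_compute(path, compute):
    """Hypothetical helper: reload a saved result, or compute and save it."""
    path = Path(path)
    if path.exists():
        return json.loads(path.read_text(encoding="utf-8"))
    result = compute()
    # Assumption: the result is JSON-serializable.
    path.write_text(json.dumps(result), encoding="utf-8")
    return result


calls = []  # records each time the slow step actually runs


def slow_step():
    """Hypothetical stand-in for an expensive analysis step."""
    calls.append("ran")
    return {"total": sum(range(10))}


# A temporary folder keeps this demo tidy.
# Assumption: in real use, you pick a folder that outlasts the idle period.
with tempfile.TemporaryDirectory() as folder:
    cache = Path(folder) / "summary.json"  # hypothetical file name
    first = load_or_compute(cache, slow_step)   # computes and saves
    second = load_or_compute(cache, slow_step)  # reloads from the file

print(first, second, len(calls))  # {'total': 45} {'total': 45} 1
```

The helper doesn't detect changed inputs, so delete the cache file when your data or code changes.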
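
For the **SSH hosts** item, it can help to confirm that your existing key still logs in before you reconnect a server. This is a minimal sketch, assuming the OpenSSH client is installed on your computer. The helper names, host, and key path are hypothetical, and this check is separate from how Claude itself connects.

```python
import os
import shlex
import subprocess


def ssh_check_command(host, key_path):
    """Hypothetical helper: build an ssh command that logs in and runs `true`."""
    return [
        "ssh",
        "-i", os.path.expanduser(key_path),
        "-o", "IdentitiesOnly=yes",  # don't offer unrelated keys from an agent
        "-o", "BatchMode=yes",       # fail instead of prompting
        "-o", "ConnectTimeout=10",   # seconds to wait for the connection
        host,
        "true",
    ]


def key_login_works(host, key_path):
    """Hypothetical helper: return True if the login check exits with status 0."""
    # Assumption: the OpenSSH client is on your PATH.
    result = subprocess.run(ssh_check_command(host, key_path), capture_output=True)
    return result.returncode == 0


# Hypothetical host and key. This prints the command without connecting.
print(shlex.join(ssh_check_command("you@lab.example.org", "~/.ssh/id_ed25519")))
```

Call `key_login_works` with your own host and key to run the check. Because batch mode never prompts, the check can also fail if the host key isn't known yet or if a passphrase-protected key isn't loaded in your SSH agent.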

## Add work from the Claude Science desktop app to Claude

Go to [claude.ai/move-claude-science](https://claude.ai/move-claude-science) to add your Claude Science app work to Claude or to get answers about moving. On Team and Enterprise plans, an admin may need to allow the move first.