# Work with your team in Claude Science
Source: https://claude.com/docs/claude-science-in-claude/work-with-your-team

Share an analysis with teammates, write up results together, and build on shared projects, skills, and plugins in Claude Science.

> [!NOTE]
>
> **Claude Science has moved into Claude.** The standalone Claude Science desktop app has closed, and Claude Science is now available to [turn on in Claude](/docs/claude-science-in-claude/overview#turn-on-claude-science). If you used the app before, [add your work to Claude](https://claude.ai/move-claude-science) or see the [migration FAQ](/docs/claude-science/migration-faq).

With Claude Science, you can share an analysis, write up results together, and give your lab the same projects and skills to build on. On Team and Enterprise plans, an Owner controls which kinds of sharing are turned on.

## Share an analysis

Select **Share** at the top of a chat to [share a view-only snapshot](https://support.claude.com/en/articles/16762496) of it. Chats you added from the Claude Science desktop app can't be shared this way.

What people can see in the snapshot depends on who they are:

* **Teammates in your Team or Enterprise organization**: on a computer, they can explore figures, tables, protein structures, and other results in interactive viewers. They don't need to add the **Claude Science** plugin, as long as your organization makes it available to them. Treat files you attached as shared with them too: if they [continue the chat](#continue-a-shared-analysis), they keep a copy of its messages and files. A result's **Details** can also show them the names of its data files and the code Claude ran in the chat, including any keys or passwords typed into it.
* **People outside your organization, or anyone you share with from an individual plan**: they can read the messages, but can't open figures, tables, or other files.

On Team and Enterprise plans, you can share a chat in which Claude ran code only if all of these settings are on in [**Organization settings > Data and privacy**](https://claude.ai/admin-settings/data-privacy-controls):

* **Share chats**
* **Share chats that use connectors**, even if the chat used no connector
* **Share cloud sessions**

To share a chat outside your organization, **Share chats externally** must also be on. It's off by default.

For the interactive viewers to work, **Artifacts** must also be on in [**Organization settings > Artifacts**](https://claude.ai/admin-settings/artifacts).
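
These requirements add up depending on how you share. The following minimal sketch restates them as a checklist for a chat in which Claude ran code. The setting labels come from this page, but `missing_settings` and its parameters are hypothetical: the function doesn't read your organization's settings, so you pass in the ones you see turned on.

```python
# Hypothetical checklist, not a Claude API. Labels match the settings pages.
CODE_CHAT_SETTINGS = [
    "Share chats",
    "Share chats that use connectors",  # required even if no connector was used
    "Share cloud sessions",
]


def missing_settings(
    enabled: set[str], external: bool = False, viewers: bool = False
) -> list[str]:
    """Return the required settings that aren't in `enabled`."""
    required = list(CODE_CHAT_SETTINGS)
    if external:
        required.append("Share chats externally")  # off by default
    if viewers:
        required.append("Artifacts")
    return [name for name in required if name not in enabled]


# Example: sharing with teammates who need the interactive viewers.
enabled = {"Share chats", "Share cloud sessions", "Artifacts"}
print(missing_settings(enabled, viewers=True))
# ['Share chats that use connectors']
```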

## Continue a shared analysis

On Team and Enterprise plans without HIPAA compliance enabled, you can build on the results in a Claude Science chat that someone in your organization shared. Open the shared chat on a computer, then start your own chat in one of two ways:

* **Continue the analysis**: select **Continue in your own chat** at the bottom, and tell Claude what to do next.
* **Ask about one result**: open a figure or table, click the part you want to ask about, and send a comment. The comment goes to Claude in your new chat.

Your chat keeps a copy of the shared messages and files, including files your teammate attached. Their chat doesn't change.

## Share a single result

You can share a link to a result, such as a figure, table, or protein structure, without sharing the chat. Open the result in your chat on a computer, select **Share** above it, and choose who can see it. Some results don't have a **Share** button, including SVG figures and, on individual plans, PDFs made with LaTeX.

The link shows a copy of the version you shared. To update that copy, open the newer version and select **Share** (or **Shared**) again. A shared notebook file includes its code, so check it for keys and passwords before you share it.
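
A quick scan can help with that check. This minimal sketch assumes the notebook is a Jupyter `.ipynb` file (JSON with a `cells` list) and that you have a copy of it. The `find_secrets` helper and its patterns are hypothetical examples, not part of Claude Science.

```python
import json
import re

# Hypothetical patterns; extend them for the services your lab uses.
PATTERNS = [
    # A secret-looking name assigned a quoted literal, such as API_KEY = "..."
    re.compile(
        r"""(api[_-]?key|token|secret|password)\w*["']?\s*[=:]\s*["'][^"']+["']""",
        re.IGNORECASE,
    ),
    # The header line of a PEM private key
    re.compile(r"-----BEGIN [A-Z ]*PRIVATE KEY-----"),
]


def find_secrets(notebook_json: str) -> list[tuple[int, int]]:
    """Return (cell, line) positions, counted from 1, that match a pattern."""
    hits = []
    # Assumes the Jupyter .ipynb layout: a top-level "cells" list.
    cells = json.loads(notebook_json).get("cells", [])
    for cell_no, cell in enumerate(cells, start=1):
        # "source" can be one string or a list of lines; join handles both.
        text = "".join(cell.get("source", ""))
        for line_no, line in enumerate(text.splitlines(), start=1):
            if any(pattern.search(line) for pattern in PATTERNS):
                hits.append((cell_no, line_no))
    return hits


# A made-up notebook: one hard-coded key, one value read from the environment.
demo = json.dumps({"cells": [
    {"cell_type": "code", "source": ["import os\n", 'API_KEY = "placeholder"\n']},
    {"cell_type": "code", "source": ['token = os.environ["LAB_TOKEN"]\n']},
]})
print(find_secrets(demo))  # [(1, 2)]
```

The sketch reports positions instead of the matched text, so it doesn't print the secret. It reads only cell source and can miss keys in other forms or in cell outputs, so read through the notebook as well.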

## Write up results together

Ask Claude for a doc: "Turn these results into a Claude Doc I can share with my lab." Open the doc and select **Share** to invite people. In [Claude Docs](https://support.claude.com/en/articles/16923645), people with edit access can write at the same time, leave comments, and ask Claude for changes.

## Share a project

On Team and Enterprise plans, [share a project](https://support.claude.com/en/articles/9519189) so teammates can start their own Claude Science chats from the same files and instructions. Open the project and select **Share**. If you see a **Project coordinator** switch when you create a project you plan to share, turn it off, because Claude Science doesn't work with it in shared projects yet.

Projects you [added from the Claude Science desktop app](https://claude.ai/move-claude-science) can be shared the same way. Check a project's files before you share it, because teammates can see them. The files include your chats' titles, code, and outputs, plus any chats or project memories that came over as files.

## Share a pipeline as a skill or plugin

Save a pipeline as a [skill](/docs/skills/how-to) so everyone in your lab can run the same steps on their own data. To bundle several skills with the connectors they use, [make a plugin](/docs/plugins/create-with-claude). Sharing either one requires a Team or Enterprise plan.

1. In the chat where you ran the analysis, ask Claude: "Package this RNA-seq pipeline as a .skill file for my lab. Include the scripts, package versions, and quality control thresholds. Leave out data and keys."
2. Select **Save skill** on the `.skill` file that Claude sends.
3. In a new chat, test the skill on a dataset you know well.
4. Open the skill's menu in [your skills](https://claude.ai/customize/skills/yours), select **Share**, and add your teammates.
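
Before you share, you can confirm that data and keys were left out of the package. This minimal sketch assumes the `.skill` file is a ZIP archive that you downloaded. The `suspect_entries` helper, the file patterns, and the sample file names are hypothetical.

```python
import io
import zipfile
from fnmatch import fnmatchcase
from pathlib import PurePosixPath

# Hypothetical patterns for sequencing data and credential files.
SUSPECT = ["*.fastq", "*.fastq.gz", "*.bam", "*.h5ad", "*.pem", "*.key", ".env"]


def suspect_entries(archive) -> list[str]:
    """List files in the archive whose names match a suspect pattern.

    `archive` can be a path or a binary file object. Assumes ZIP format.
    """
    with zipfile.ZipFile(archive) as zf:
        names = [info.filename for info in zf.infolist() if not info.is_dir()]
    return [
        name
        for name in names
        if any(fnmatchcase(PurePosixPath(name).name.lower(), p) for p in SUSPECT)
    ]


# Build a made-up archive in memory to stand in for the downloaded file.
demo = io.BytesIO()
with zipfile.ZipFile(demo, "w") as zf:
    zf.writestr("rnaseq/scripts/qc.py", "MIN_READS = 1000\n")
    zf.writestr("rnaseq/sample1.fastq.gz", b"")

print(suspect_entries(demo))  # ['rnaseq/sample1.fastq.gz']
```

This checks file names only, so also read the scripts for keys typed into the code.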

Teammates who turn the skill on can ask Claude to run it, and they get your updates. To run it on [their own compute](/docs/claude-science-in-claude/your-own-compute), they need a copy of its scripts on that machine.
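
If the scripts were copied by hand, that copy may fall behind when you update the skill. One way to check is to compare SHA-256 checksums, as in this minimal sketch. It assumes both the skill's current scripts and the installed copy are folders on the same machine; the helper names and file names are hypothetical.

```python
import hashlib
import tempfile
from pathlib import Path


def digests(root: Path) -> dict[str, str]:
    """Map each file's path relative to `root` to its SHA-256 digest."""
    return {
        path.relative_to(root).as_posix(): hashlib.sha256(path.read_bytes()).hexdigest()
        for path in root.rglob("*")
        if path.is_file()
    }


def stale_scripts(skill_dir: Path, installed_dir: Path) -> list[str]:
    """Hypothetical helper: list skill files that are missing or differ."""
    want, have = digests(skill_dir), digests(installed_dir)
    return sorted(name for name, digest in want.items() if have.get(name) != digest)


# Made-up folders: qc.py changed, plot.py is new, align.py matches.
with tempfile.TemporaryDirectory() as tmp:
    skill, installed = Path(tmp, "skill"), Path(tmp, "installed")
    skill.mkdir()
    installed.mkdir()
    (skill / "align.py").write_text("THREADS = 8\n")
    (installed / "align.py").write_text("THREADS = 8\n")
    (skill / "qc.py").write_text("MIN_READS = 2000\n")
    (installed / "qc.py").write_text("MIN_READS = 1000\n")
    (skill / "plot.py").write_text("DPI = 300\n")
    stale = stale_scripts(skill, installed)

print(stale)  # ['plot.py', 'qc.py']
```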

Share a plugin the same way, from [your plugins](https://claude.ai/customize/plugins/yours). This includes Specialists you [added from the Claude Science desktop app](https://claude.ai/move-claude-science), which come over as plugins.

## Give a member's skill or plugin to your whole organization

On Team and Enterprise plans, an Owner can add a member's skill or plugin for everyone once that member publishes it:

1. In [**Organization settings > Policy**](https://claude.ai/admin-settings/skills?tab=policy), check that **Publishing** is set to **Open** or **Requires review**.
2. Ask the member to open their skill or plugin and select **Publish to org**.
3. If you require review, open their request in [**Organization settings > Requests**](https://claude.ai/admin-settings/skills?tab=requests), select **Approve**, and confirm.
4. In [**Organization settings > Plugins**](https://claude.ai/admin-settings/skills?tab=inventory), find the published copy, which is the one not marked **Member**. Open the menu at the end of its row and select **Default access**.
5. Choose **Added by default** to let members turn it off, or **Required** to keep it on.

> [!NOTE]
>
> If your settings have one **Plugins & skills** page, use its **Policy**, **Requests**, and **Inventory** tabs, and choose **Installed by default** or **Required**.

The member's later edits reach everyone only when they publish again. For custom roles and access by group on Enterprise plans, see [Manage plugins for your organization](/docs/plugins/admin).