# Your own compute in Claude Science
Source: https://claude.com/docs/claude-science-in-claude/your-own-compute

Run Claude Science code on your own computer, server, lab machine, or cluster.

> [!NOTE]
>
> **Claude Science has moved into Claude.** The standalone Claude Science desktop app has closed, and Claude Science is now available to [turn on in Claude](/docs/claude-science-in-claude/overview#turn-on-claude-science). If you used the app before, [add your work to Claude](https://claude.ai/move-claude-science) or see the [migration FAQ](/docs/claude-science/migration-faq).

Claude can run code in three places:

| | Anthropic's cloud (default) | Your own computer | Server, lab machine, or cluster |
| - | - | - | - |
| **Best for** | Quick analyses and small datasets | Keeping data loaded longer | Large or long-running jobs |
| **What you need** | Nothing to set up | Mac, Linux computer, or Windows PC. Intel Macs need desktop app version 19.9903 or later, and Windows on Arm PCs need 19.17116 or later. | Linux machine, Apple silicon Mac, or [Windows PC with WSL](#connect-to-wsl-on-windows) |
| **Files Claude can use** | Files you attach to the chat | Files you attach to the chat, and folders you add | Files in folders you name, and files you attach to the chat (except on a Mac connected with remote control) |
| **GPUs** | No | NVIDIA and Apple silicon GPUs, [with extra setup](#on-your-own-computer) | NVIDIA GPUs, and Apple silicon GPUs [with extra setup](#use-the-gpu-on-a-mac) |

**For cloud GPUs**: A new [plugin](https://claude.ai/directory/modal) for Modal is available in the Claude Directory. Usage is billed to your Modal workspace. On Team and Enterprise plans, an Owner must add the plugin first.

## On your own computer

In the [Claude desktop app](https://claude.com/download), go to [**Science**](https://claude.ai/desktop/science) in the sidebar and turn on **Let Claude Science run code on this computer** under **Your computer**. If your sidebar doesn't show **Science**, look in **Settings > Capabilities**. If you don't see the switch, update the app. If it's grayed out or still missing, ask for an analysis in a Claude Science chat, then pick your computer from the menu at the top that shows **Cloud computer** or your computer's name.

To help protect your Mac or Windows PC, code runs by default in a virtual machine, separate from your other software and from files you haven't added. Unless you raise its limits, the virtual machine can use up to 4 processor cores and 4 GB of memory, or up to 8 GB if your computer has more than 16 GB of memory. On Intel Macs and Windows on Arm PCs, the default memory limit is always 4 GB.
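
The default memory rule can be written out as a short function. This is a minimal sketch of the rule as described here, not how the app computes it. The function name and platform labels are made up for illustration.

```bash
# Hypothetical helper: print the virtual machine's default memory limit in GB.
# Arguments: a platform label (assumed names), then the computer's memory in whole GB.
default_vm_memory_gb() {
  local platform="$1" ram_gb="$2"
  case "$platform" in
    # Intel Macs and Windows on Arm PCs always default to 4 GB.
    intel-mac|windows-arm) echo 4; return ;;
  esac
  # Other computers get 8 GB only when they have more than 16 GB.
  if [ "$ram_gb" -gt 16 ]; then echo 8; else echo 4; fi
}

default_vm_memory_gb apple-silicon-mac 32  # prints 8
default_vm_memory_gb apple-silicon-mac 16  # prints 4
default_vm_memory_gb intel-mac 64          # prints 4
```

A computer with exactly 16 GB stays at 4 GB, because the higher default needs more than 16 GB.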

To raise these limits, open a chat that uses your computer in the desktop app. Select the computer icon (**Compute**) at the top right, then select your computer under **Remote compute**. Choose a **Memory limit** and **Processor limit**, then restart the app. On Windows, with desktop app version 19.39161 or later, you can also choose a **Disk size** of up to 100 GB. You can't shrink the disk afterward. If you need more, connect [a server, lab machine, or cluster](#on-a-server-lab-machine-or-cluster), or tell us what you need at [claude-science-feedback@anthropic.com](mailto:claude-science-feedback@anthropic.com).

> [!NOTE]
>
> Anthropic uses Claude to summarize the feedback you email to [claude-science-feedback@anthropic.com](mailto:claude-science-feedback@anthropic.com) and shares that feedback within Anthropic. Anthropic may use your feedback to improve its products and safety models. Don't send passwords, keys, patient data, or unpublished results.

To let code in the virtual machine use a folder, select **+** in the message box, then **Add folder**. Code can read, save, and overwrite files there. Once you allow deleting in that folder, code can also delete files permanently. Saving needs desktop app version 19.9903.1 or later.

You can run code directly on an Apple silicon Mac, in a sandbox. Code can use your installed software, but your files are less protected than in the virtual machine. In this mode, code can read folders you add, but can't change them. In a chat that uses your Mac, select **Compute**, select your Mac, then turn on **Run directly on this Mac**. This applies to all your Claude Science chats on that Mac, and needs desktop app version 19.9903 or later. On Team and Enterprise plans, it needs version 19.28495 or later, and [an Owner must allow it](#team-and-enterprise-plans).

If your Apple silicon Mac can't run the virtual machine (for example, on macOS 13), there's no **Run directly on this Mac** switch. With desktop app version 19.39161 or later, the chat offers to run code directly instead. To undo that choice, turn off **Let Claude Science run code on this computer**. If code doesn't run on macOS 13, update to macOS 14 or later to use the virtual machine.

To use all of your computer's cores and memory, use its GPU, or read large files from your folders, connect your Apple silicon Mac or Linux computer with [remote control](#connect-with-remote-control). On Linux, answer yes when setup asks about an NVIDIA GPU. Code then runs in a sandbox instead of a virtual machine. The sandbox helps keep your computer and data safe by limiting which files and sites the code can reach. A Mac's GPU needs [extra setup](#use-the-gpu-on-a-mac).
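
Before you connect a Linux computer, it can help to see what hardware it has. This sketch assumes the NVIDIA driver provides `nvidia-smi`, and the helper name is hypothetical. It checks only what the driver reports, not what the sandbox can reach.

```bash
# Hypothetical helper: succeed if nvidia-smi exists and lists at least one GPU.
# Assumes each device line from "nvidia-smi -L" starts with "GPU ".
has_nvidia_gpu() {
  command -v nvidia-smi >/dev/null 2>&1 && nvidia-smi -L 2>/dev/null | grep -q '^GPU '
}

# Show the processor count and total memory on Linux.
echo "Cores: $(nproc)"
grep MemTotal /proc/meminfo

if has_nvidia_gpu; then
  echo "NVIDIA GPU found"
else
  echo "No NVIDIA GPU found"
fi
```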

On Windows, [run code directly](#run-code-directly-on-windows) to use your Windows software, all your cores, or your NVIDIA GPU. You can also [connect to WSL](#connect-to-wsl-on-windows) for large files, large jobs, or your NVIDIA GPU.

### Run code directly on Windows

You need desktop app version 19.28495 or later, and Windows 11 24H2 or later with the November 2026 update. On an Arm PC, you need the Arm version of the app, 19.39161 or later, and Windows 11 26H1 isn't supported yet. On Team and Enterprise plans, [an Owner must allow it](#team-and-enterprise-plans).

> [!WARNING]
>
> Code can use your GPU and installed software, but your files are less protected than in the virtual machine. Malicious code could reach them. Code can also permanently delete files in folders you add.

In a chat that [uses your PC](#on-your-own-computer), select **Compute**, select your PC, then turn on **Run directly on this PC**. This applies to all your Claude Science chats on that PC.

If your PC can't run the virtual machine, select **Turn on** when the chat offers to run code directly. This needs version 19.39161 or later.

Claude can run Python with pip packages, programs in your Program Files folder, and R scripts with the R you've installed. With version 19.39161 or later, packages come from your organization's package mirror if it has one, and installs fail if the mirror needs a login. Earlier versions use public PyPI.

Some tools don't work yet or may fail:

* Conda packages and Claude Science's built-in R don't work yet. To use them, turn off **Run directly on this PC**, or [connect another machine](#on-a-server-lab-machine-or-cluster) if your PC can't run the virtual machine.
* Git and Node.js scripts may not work.
* Programs that need a license server or are installed in your user folder may not work.

### Run code on a Linux computer

On Linux, turn on [**Let Claude Science run code on this computer**](#on-your-own-computer) to run code directly on your computer, in a sandbox. Code can use your installed software, but your files are less protected than in a virtual machine. This needs desktop app version 19.28495 or later and Linux kernel 5.14 or later. On Team and Enterprise plans, [an Owner must allow it](#team-and-enterprise-plans).
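
One way to check the kernel requirement is to compare `uname -r` with 5.14. This minimal sketch assumes GNU `sort` with `-V`, and the helper name is hypothetical.

```bash
# Hypothetical helper: succeed if version $1 is equal to or newer than version $2.
# Assumes GNU sort, whose -V option orders version numbers field by field.
version_at_least() {
  [ "$(printf '%s\n%s\n' "$2" "$1" | sort -V | head -n 1)" = "$2" ]
}

# Drop the distribution suffix, so "6.8.0-45-generic" becomes "6.8.0".
kernel="$(uname -r | cut -d- -f1)"

if version_at_least "$kernel" 5.14; then
  echo "Kernel $kernel meets the 5.14 minimum"
else
  echo "Kernel $kernel is older than 5.14"
fi
```

Version ordering matters here: 5.4 is older than 5.14, even though it looks larger as a decimal number.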

## On a server, lab machine, or cluster

Choose how to connect your machine:

* **Remote control (recommended)**: [run one command on the machine](#connect-with-remote-control) to connect it over HTTPS. Code runs in a [sandbox](#turn-off-the-sandbox) that limits which files and sites it can reach.
* **SSH**: [connect from the Claude desktop app](#connect-over-ssh) if a firewall blocks remote control or you already use SSH. Claude runs shell commands as you, without a sandbox, and your computer needs to stay awake with the app open while Claude works.

You can use [your own computer](#on-your-own-computer) and a machine connected with remote control in the same chat. To run jobs on more than one server or cluster in the same chat, connect over SSH.

> [!NOTE]
>
> To use a machine connected with remote control in a chat you moved from the Claude Science app, ask Claude for the machine by name, then select **Allow**. In most moved chats, the machine replaces your own computer, and you can't switch back. To use both, or if the machine doesn't connect, start a new chat in the same project.

Claude can't use Claude in Chrome in a chat whose only machine is connected with remote control, even after you disconnect that machine. To use Chrome, start a separate chat.

When you chat in a project, Claude can copy files uploaded to that project to a Linux machine connected with remote control, so code there can use them.

### Connect with remote control

1. Go to [claude.ai/science](https://claude.ai/science), select **Add compute** under **Remote compute**, and copy the command.
2. Run the command in a terminal on the machine you're connecting. Sign in with the same Claude account and organization, and answer yes to the questions. On a Mac, answer no to the GPU question unless you [need the GPU](#use-the-gpu-on-a-mac). Setup also asks where to save your results. Press Enter to use `~/claude-science-work`, or enter a new folder outside your data folders.
3. Back in the **Add compute** window, pick the machine and select **Start new chat**.
4. Name the folder with your data when you ask for an analysis: "Plot the counts in /data/liver-rnaseq." By default, Claude reads your data folders without changing them, and saves results in the folder you chose. Reports and exports stay in `~/claude-science`, and on Linux, so do copies of finished files.

On a Slurm cluster, ask Claude to submit a Slurm job for large analyses or GPU work. To keep data loaded between steps, ask Claude to run the chat's code in one Slurm job. That job uses your allocation until it has been idle for half an hour or reaches its time limit, which is 8 hours unless you ask for a different one. To use several nodes or your own Slurm scripts, allow Claude to submit the job as you, outside the [sandbox](#turn-off-the-sandbox).
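
A multi-node script of your own might look like the sketch below. The helper name, job name, node count, GPU request, and `analyze.py` are all assumptions, and your cluster may also need a partition or account.

```bash
# Hypothetical helper: write an example Slurm batch script to the path in $1.
write_slurm_script() {
  cat > "$1" <<'EOF'
#!/bin/bash
#SBATCH --job-name=liver-rnaseq
#SBATCH --nodes=2
#SBATCH --ntasks-per-node=1
#SBATCH --gres=gpu:1
#SBATCH --time=08:00:00

# The values above are assumptions: two nodes, one task and one GPU per node, 8 hours.
# analyze.py is a hypothetical script. srun starts one copy of it on each node.
srun python3 analyze.py
EOF
}
```

For example, run `write_slurm_script job.sbatch`, review the file, then ask Claude to submit it. Because it uses two nodes, it runs as you, outside the sandbox.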

To keep a Linux machine connected after you close the terminal, answer yes when setup asks to keep it running. If you connect a Mac or WSL, leave the terminal open to stay connected, and run the command again after a restart.

If the machine sleeps or goes offline, it can reconnect to your chat by itself, even days later, until you disconnect it. You need to allow it again in these cases:

* The machine restarts.
* Your chat hasn't used it for three days, or for one day if the machine runs Claude Code 2.1.358 or earlier.
* Several of your chats are connected to it, and your chat hasn't used it for a shorter time, as little as four hours.
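
The idle times can be summarized as a rough worst-case estimate. This sketch assumes that GNU `sort -V` is available. The helper name is hypothetical.

```bash
# Hypothetical helper: print the fewest idle hours before you may need to allow the machine again.
# Arguments: the machine's Claude Code version, then yes if several of your chats are connected to it, or no.
idle_hours_before_reallow() {
  local version="$1" several="$2"
  if [ "$several" = "yes" ]; then
    # Several chats connected: as little as four hours.
    echo 4
  elif [ "$(printf '%s\n%s\n' "$version" 2.1.358 | sort -V | tail -n 1)" = "2.1.358" ]; then
    # Version 2.1.358 or earlier: one day.
    echo 24
  else
    # Newer versions: three days.
    echo 72
  fi
}

idle_hours_before_reallow 2.1.358 no  # prints 24
idle_hours_before_reallow 2.1.359 no  # prints 72
```

Run `~/.local/bin/claude --version` on the machine to see which version it has.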

To save results in a different folder later, run this command on the machine. If the machine is connected in an open terminal, press **Ctrl+C** there first. Use a new or empty folder outside your data folders. This works only with the sandbox on.

```bash
~/.local/bin/claude update && ~/.local/bin/claude remote-control --only-plugins claude-science --config claude-science.work_folder=/path/to/folder
```
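
To check a folder against those two conditions first, you could use something like this sketch. It assumes a Linux machine with GNU `realpath`, checks one data folder at a time, and uses a hypothetical helper name.

```bash
# Hypothetical helper: check that results folder $1 is new or empty and outside data folder $2.
check_work_folder() {
  local work data
  # Assumes GNU realpath, whose -m option resolves paths that don't exist yet.
  work="$(realpath -m "$1")"
  data="$(realpath -m "$2")"

  # The trailing slash also catches the case where both paths are the same.
  case "$work/" in
    "$data"/*) echo "inside data folder"; return 1 ;;
  esac

  # ls -A includes hidden files, so any output means the folder isn't empty.
  if [ -e "$work" ] && [ -n "$(ls -A "$work")" ]; then
    echo "not empty"
    return 1
  fi
  echo "ok"
}
```

For example, run `check_work_folder /path/to/folder /data/liver-rnaseq`, and repeat it for each data folder you use.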

In a new chat, Claude asks to use the machine you used last. Select **Allow**, or connect a different one from **Add compute**. If the machine doesn't connect, see [Troubleshooting](/docs/claude-science-in-claude/troubleshooting#when-your-server-lab-machine-or-cluster-doesn%E2%80%99t-connect). To see your machines, or get the steps to disconnect one from all chats, go to **Remote compute** at [claude.ai/science](https://claude.ai/science).

### Connect over SSH

You can connect to Linux machines and Apple silicon Macs over SSH.

> [!WARNING]
>
> Over SSH, Claude can run shell commands as you, with no sandbox. It can do anything you can on that machine, including changing and deleting files. In **Auto** mode, Claude doesn't ask before each command, but an automated safety check reviews it first.

1. In the [Claude desktop app](https://claude.com/download), go to [**Science**](https://claude.ai/desktop/science) in the sidebar, select **Add compute** under **Remote compute**, then select **Connect over SSH instead** if you see it. This needs version 18.57950 or later.
2. Pick your machine, or select **Add SSH connection** to add it. On Windows, the app doesn't use SSH keys or config inside WSL, so copy your key to the `.ssh` folder in your Windows user folder.
3. Select **Connect** (or **Start new chat**, then send the message). When Claude asks, select **Allow**. Claude can then use the machine in your other chats in the app too.
4. If Claude can't run Claude Science code on the machine, update the app. If it still can't, also turn on [**Let Claude Science run code on this computer**](#on-your-own-computer). The code still runs on the machine you connected.
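
If your key lives inside WSL, copying it to Windows might look like this sketch, run from the Ubuntu terminal. The helper name is hypothetical, and it assumes the public key sits next to the private key with a `.pub` suffix.

```bash
# Hypothetical helper: copy key $1 and its .pub file into the .ssh folder under $2.
# Assumes $2 is your Windows user folder as WSL sees it.
copy_ssh_key() {
  local key="$1" dest="$2/.ssh" file name
  mkdir -p "$dest" || return 1
  for file in "$key" "$key.pub"; do
    name="$(basename "$file")"
    if [ -e "$dest/$name" ]; then
      # Leave an existing Windows key untouched.
      echo "skipped $name"
    else
      cp "$file" "$dest/" || return 1
      echo "copied $name"
    fi
  done
}
```

For example, `copy_ssh_key ~/.ssh/id_ed25519 /mnt/c/Users/yourname`, where the key name and `yourname` are placeholders and `/mnt/c` is WSL's default mount for the C drive. This copies only the key, not host entries from your WSL SSH config.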

Keep your computer awake and the app open while Claude works. Claude runs your own programs and Slurm jobs as shell commands, with no sandbox. If Claude Science's sandbox can't start on the machine, Claude can run analysis code without it. With desktop app version 19.28495 or later, select **Allow** when the app asks to run code there without a sandbox. The app asks only in chats that you write in the desktop app. It doesn't ask in the new version of projects, or in most chats on Team and Enterprise plans.

With desktop app version 19.9903 or later, Claude Science code can use a Linux machine's NVIDIA GPUs. On a cluster, or if the code can't reach the GPU, ask Claude to use plain SSH commands for GPU work.

Claude can export an analysis and copy files between the machine and the chat. It can also copy large files from the machine to a folder you've added from your computer. These features need desktop app version 19.9903 or later.

With version 19.28495 or later, new chats that run sandboxed code on the same machine share package environments, unless the machine uses Slurm or a network home folder.

> [!NOTE]
>
> When SSH chats don't share environments, starting a chat can delete inactive chats' Python and R packages to free disk space. Your work files stay. If you return to one of those chats, Claude reinstalls the packages, except any added with shell commands.
>
> The cleanup can break a program you left running with those packages, such as in `tmux`. Before you start a long-running program, ask Claude to create a separate environment for it.
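
A separate environment could be as simple as a Python virtual environment in a folder you own. This sketch shows one possible setup, not what Claude necessarily runs. It assumes `python3` with `venv` and `tmux` are installed. The helper and session names are hypothetical.

```bash
# Hypothetical helper: build a dedicated environment, then start a script in tmux.
# Arguments: environment folder, requirements file, Python script (absolute paths assumed).
start_long_job() {
  local env_dir="$1" requirements="$2" script="$3"
  python3 -m venv "$env_dir" || return 1
  # Install with the environment's own interpreter so packages land inside it.
  "$env_dir/bin/python" -m pip install -r "$requirements" || return 1
  # -d starts the session detached. "long-job" is an assumed session name.
  tmux new-session -d -s long-job "$env_dir/bin/python" "$script"
}
```

For example, `start_long_job ~/envs/long-job ~/project/requirements.txt ~/project/train.py`, with your own paths. Run `tmux attach -t long-job` to watch it.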

### Connect to WSL on Windows

To use Ubuntu in Windows Subsystem for Linux (WSL 2) on your own PC, [connect with remote control](#connect-with-remote-control) and run the command in the Ubuntu terminal. Code runs in a sandbox. Leave that terminal open to stay connected, and run the command again after a restart.

You can also connect over SSH with these steps. Over SSH, shell commands run with no sandbox, and can change your Windows files too.

1. In the Ubuntu terminal, run `sudo apt install openssh-server bubblewrap`, then `sudo service ssh start`.
2. Run `hostname -I` there to get Ubuntu's address.
3. Follow the steps to [connect over SSH](#connect-over-ssh). For the SSH host, enter your Ubuntu username and that address as `username@address`. Select **Trust and connect**, then enter your Ubuntu password.
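
`hostname -I` can list more than one address. This sketch builds the `username@address` value from the first one, assuming that's the address Windows can reach. The helper name, username, and addresses are made up.

```bash
# Hypothetical helper: join a username with the first address in a space-separated list.
ssh_host_entry() {
  local user="$1" addresses="$2"
  # Assumption: the first address is the one to use. %% drops everything from the first space.
  printf '%s@%s\n' "$user" "${addresses%% *}"
}

# Example values only.
ssh_host_entry ada "172.20.10.5 172.17.0.1"  # prints ada@172.20.10.5
```

In the Ubuntu terminal, `ssh_host_entry "$(whoami)" "$(hostname -I)"` fills in your real values.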

Keep the Ubuntu window open or minimized while Claude works. After a restart, open Ubuntu again. If Claude can't connect over SSH, run `hostname -I` there to check the address.

### Let code change your files

On a Linux machine you [connect with remote control](#connect-with-remote-control), ask Claude to change or save files in a folder, then choose how much to allow:

* **Every chat on that machine**: accept when Claude offers to change **File access** from **Read-only** to **Read and write**. Claude can then change files in most of your folders without asking again. To turn this off, ask Claude to set it to **Read-only**. Code that's already running can change files until it stops.
* **One folder in one chat**: tell Claude to ask for only that folder, then allow it. This lasts for the rest of that chat.

Slurm batch jobs in the sandbox can still only read these folders.

> [!WARNING]
>
> Code can change and delete your files with no undo, or leave a file that later runs as you, outside the sandbox. For riskier folders, such as one that holds programs, Claude explains the risk and asks again.

If you connected the machine on or before December 17, 2026, first run the **Add compute** command on it again and answer yes to the questions.
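
Because changes have no undo, you may want a copy of the folder before you allow writing. This is a minimal sketch using `tar`, with a hypothetical helper name. It isn't part of Claude Science.

```bash
# Hypothetical helper: archive folder $1 into folder $2 and print the archive's path.
snapshot_folder() {
  local src="$1" dest="$2" archive
  mkdir -p "$dest" || return 1
  # A timestamp in the name keeps earlier snapshots from being overwritten.
  archive="$dest/$(basename "$src")-$(date +%Y%m%d-%H%M%S).tar.gz"
  # -C stores paths relative to the folder's parent, not as absolute paths.
  tar -czf "$archive" -C "$(dirname "$src")" "$(basename "$src")" && echo "$archive"
}
```

For example, `snapshot_folder /data/liver-rnaseq /path/to/backups`. With **Read and write** access, code can change most of your folders, so move the archive off the machine.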

### Let code reach more websites

If code in the [sandbox](#turn-off-the-sandbox) on a machine you connected can't reach a site, ask Claude to allow that site. To open HTTPS sites for the chat without naming each one, ask Claude to "allow any website". If the machine's admin limits sites, or Claude Science uses your organization's proxy, ask for permitted sites one at a time.

> [!WARNING]
>
> With any website allowed, code can send any file it can read to any site, and can reach some of your organization's internal sites. In **Auto** mode, or if you chose **Always allow** for an earlier site, Claude can allow sites without asking you to confirm.

### Check on a job from your phone

Start a long job on a machine you connected. Later, open the same chat in the Claude mobile app and ask Claude how the job is going. If the app asks, confirm it's you or sign in again.

* **Remote control**: keep the machine connected. On Linux, answer yes when setup asks to keep it running.
* **SSH**: keep your computer awake with the Claude desktop app open.

### Use the GPU on a Mac

To help protect your Apple silicon Mac, code in the [sandbox](#turn-off-the-sandbox) can't use the Mac's GPU by default. Without the GPU, PyTorch uses the CPU, and MLX doesn't work. If your admin requires a sandbox for Claude Code, you can't turn the GPU on.

> [!WARNING]
>
> With the GPU on, code can get out of the sandbox and do anything you can on that Mac.

To turn the GPU on in the desktop app, select **Also let code use your GPU** when you turn on **Run directly on this Mac**. If that setting is already on, turn it off and on again.

If you don't see that option, use remote control:

1. [Connect with remote control](#connect-with-remote-control).
2. Answer yes when setup asks to let code use your Mac's GPU, and again if it asks to restart Claude Science. Restarting stops any running code. If you've answered the GPU question before, change your answer with the next set of steps.
3. In the new chat, ask Claude to check that its code can use the GPU.

Setup asks only once. To change your answer and turn the GPU on or off:

1. Press **Ctrl+C** in the terminal where you connected the Mac.
2. Open a new terminal window and run `rm ~/.claude/state/only-plugins/state/claude-science-mac-gpu.json`.
3. Connect again from that window and answer the GPU question. If setup asks to restart Claude Science, answer yes.
4. In a new chat, ask Claude to check whether its code can use the GPU.
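
A GPU check for PyTorch could look like the sketch below, which assumes PyTorch is installed for `python3` and uses a hypothetical helper name. Ask Claude to run it in the chat, because a result from your own terminal doesn't show what sandboxed code can reach.

```bash
# Hypothetical helper: print "mps" if PyTorch can use the Mac's GPU, or "cpu" if it can't.
# Prints "check failed" if Python exits with an error, such as when PyTorch is missing.
pytorch_device() {
  python3 -c 'import torch; print("mps" if torch.backends.mps.is_available() else "cpu")' 2>/dev/null \
    || echo "check failed"
}

pytorch_device
```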

For a Mac you [connect over SSH](#connect-over-ssh), ask Claude how to turn the GPU on.

### Turn off the sandbox

On a machine you connect with the **Add compute** command, code runs in a sandbox. This helps keep your machine and data safe by limiting which files and sites the code can reach. When code needs to reach more than the sandbox allows, you can turn the sandbox off. These steps don't apply [over SSH](#connect-over-ssh). On Team and Enterprise plans, [an Owner can block this](#team-and-enterprise-plans). If the command says your admin doesn't allow it, keep the sandbox on or ask an Owner.

> [!WARNING]
>
> Without the sandbox, code can do anything you can on that machine, including deleting files and sending your passwords and data to anyone. In **Auto** mode, Claude can run code without asking you first.

1. If the machine is connected, disconnect it by pressing **Ctrl+C** in its terminal. If it's connected in the background, run `~/.local/bin/claude remote-control --only-plugins claude-science --stop` there instead.

2. In a terminal on the machine, run `~/.local/bin/claude update`, then this command. Accept the warning, sign in with the same Claude account, and answer the questions.

   ```bash
   ~/.local/bin/claude remote-control --only-plugins claude-science --dangerously-skip-sandbox
   ```

3. Start a new chat, and connect the machine from **Add compute**.

To turn the sandbox back on, repeat these steps without `--dangerously-skip-sandbox`. Code that already started may keep running.
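
The two directions differ by one flag. This sketch prints the commands for each without running anything, assuming the machine is connected in the background. Only the helper name and its `on` and `off` arguments are new.

```bash
# Hypothetical helper: print the commands to reconnect with the sandbox "on" or "off".
sandbox_commands() {
  local claude='~/.local/bin/claude' flag
  local connect="$claude remote-control --only-plugins claude-science"
  case "$1" in
    on) flag="" ;;
    off) flag=" --dangerously-skip-sandbox" ;;
    *) echo "usage: sandbox_commands on|off" >&2; return 2 ;;
  esac
  # Assumes a background connection. For one in an open terminal, press Ctrl+C instead.
  echo "$connect --stop"
  echo "$claude update"
  echo "$connect$flag"
}

sandbox_commands on
```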

## Team and Enterprise plans

> [!NOTE]
>
> If your organization has HIPAA compliance enabled, follow [the steps for HIPAA organizations](#hipaa-organizations).

If you're an Owner, choose where members can run code in [**Organization settings > Claude Science**](https://claude.ai/admin-settings/claude-science). These settings appear after you set up Claude Science, and aren't available to every organization yet:

| Setting | What members can do | Default |
| - | - | - |
| **Cloud** | Run code in Anthropic's cloud | On |
| **Members' computers** | Run code in a [virtual machine on their own computer](#on-your-own-computer) | On for Team. On Enterprise, you choose during setup. |
| **Remote Control** | Connect a server or cluster with [remote control](#connect-with-remote-control). With **Members' computers** on, they can also run code directly on their own computer ([where supported](#on-your-own-computer)), with less protection for their files. | Off |
| **SSH** | Connect a server or cluster [over SSH](#connect-over-ssh), where shell commands run with no sandbox | On |

With **Cloud** off, Claude Science's tools run code only in the other places you allow. Claude can still run commands in the cloud. A separate setting controls that: **Cloud code execution and file creation** in [**Organization settings > Capabilities**](https://claude.ai/admin-settings/capabilities). Keep that setting on, because Claude Science can't run analyses or skills in chats without it. **Cloud** also needs **Chat and Cowork unified** on.

Under **Remote compute**, you can allow **SSH** and leave **Remote Control** off. To keep Claude Science off servers and clusters, turn off both. Blocking SSH needs desktop app version 18.57950.2 or later. Changing **Remote Control** also changes it in Claude Code, and **SSH** also applies to the standalone app.

To let members run code directly on a Mac, Windows PC, or Linux computer, also leave **Desktop** on in [**Organization settings > Claude Code**](https://claude.ai/admin-settings/claude-code). Running code directly isn't available to some organizations, including HIPAA organizations.

When **Remote Control** is off, members may see **Request access** at [claude.ai/science](https://claude.ai/science). Owners can review these requests on the [**Requests** tab](https://claude.ai/admin-settings/notifications?tab=requests) in **Organization settings**.

[Over SSH](#connect-over-ssh), Claude Science code needs **Members' computers** on, but shell commands don't. SSH also needs Claude Code's **Desktop** setting left on. Leave **Computer access** on in [**Organization settings > Capabilities**](https://claude.ai/admin-settings/capabilities) so members can use **Add compute** for chats and reach their SSH machines from the web or a phone. To allow only some hosts, [restrict which hosts members can connect to](https://code.claude.com/docs/en/desktop-ssh-admin#restrict-hosts-or-turn-ssh-sessions-off).
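
These settings combine roughly as sketched below for chats in the desktop app. This is a simplified reading of this page that ignores roles, host limits, and app versions. The helper name, arguments, and output labels are made up.

```bash
# Hypothetical helper: print what members can run over SSH in chats.
# Arguments: SSH, Desktop, and Members' computers ("on" or "off"), then HIPAA ("yes" or "no").
ssh_access() {
  local ssh="$1" desktop="$2" members="$3" hipaa="$4"
  if [ "$ssh" != on ] || [ "$desktop" != on ]; then
    echo "none"
  elif [ "$members" = on ]; then
    echo "shell commands and Claude Science code"
  elif [ "$hipaa" = yes ]; then
    # HIPAA organizations need Members' computers even for shell commands.
    echo "none"
  else
    echo "shell commands only"
  fi
}

ssh_access on on off no   # prints "shell commands only"
ssh_access on on off yes  # prints "none"
```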

> [!WARNING]
>
> Outside HIPAA organizations, SSH is on by default even if you haven't set up Claude Science. If you use **Chat and Cowork unified** or Cowork in the cloud, members who add an SSH connection in the desktop app's **Code** tab can let Claude use that machine in chats and tasks.
>
> Turning off **Computer access**, for your organization or for a role, isn't enough to block SSH in the desktop app. To block SSH in chats and Cowork tasks, turn off **SSH in chats**, if you have it, in [**Organization settings > Capabilities**](https://claude.ai/admin-settings/capabilities). After you set up Claude Science, you can also turn off the same setting in [**Organization settings > Claude Science**](https://claude.ai/admin-settings/claude-science), where it's called **SSH**. To block SSH in Claude Code's desktop sessions too, [turn SSH sessions off in managed settings](https://code.claude.com/docs/en/desktop-ssh-admin#restrict-hosts-or-turn-ssh-sessions-off).

If your Enterprise organization uses [custom roles](https://claude.ai/admin-settings/roles), also turn on these permissions for the roles that need them:

* Your own computer: **Local code execution**
* Directly on a Mac, Windows PC, or Linux computer: **Local code execution**, **Claude Code**, **Claude Code cloud sessions**, and **Claude Code remote control**
* Server, lab machine, or cluster with remote control: **Claude Code**, **Claude Code cloud sessions**, **Claude Code remote control**, and **Computer access**
* Over SSH: **Claude Code** and **Computer access** to use **Add compute**, **Local code execution** to run Claude Science code, and **Connect to SSH hosts** if your organization had the standalone app turned on
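
A role that runs code in more than one way needs all the matching permissions. This sketch merges the lists above and removes repeats. The helper name and its labels are hypothetical.

```bash
# Hypothetical helper: print the combined permissions for one or more ways of running code.
role_permissions() {
  local way
  for way in "$@"; do
    case "$way" in
      own-computer) echo "Local code execution" ;;
      direct) printf '%s\n' "Local code execution" "Claude Code" \
        "Claude Code cloud sessions" "Claude Code remote control" ;;
      remote-control) printf '%s\n' "Claude Code" "Claude Code cloud sessions" \
        "Claude Code remote control" "Computer access" ;;
      # Assumes the role uses Add compute and runs Claude Science code over SSH.
      ssh) printf '%s\n' "Claude Code" "Computer access" "Local code execution" ;;
    esac
  done | sort -u
}

role_permissions own-computer remote-control
```

If your organization had the standalone app turned on, add **Connect to SSH hosts** to the `ssh` result.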

If you limit SSH by role, that limit still applies to chats and Cowork tasks now that the standalone app has closed, as long as the app was turned on when it closed. Have members update if their Claude desktop app is older than version 18.57950.2, because older versions don't apply the limit or the **SSH** setting.

In HIPAA organizations, or if members connect through a proxy that changes or removes standard browser headers, have members update to version 20.35637.0 or later once it's available. For these members, earlier versions stopped applying the role-based SSH limit when the standalone app closed. Until they update to 20.35637.0, you can turn off **SSH** for your whole organization.

By default, members who connect with remote control (Claude Code 2.1.347 or later) can [turn off the sandbox](#turn-off-the-sandbox) or allow Slurm jobs outside it. To block both, an Owner adds `"remoteTools": { "allowWithoutSandbox": false }` in [**Organization settings > Claude Code > Managed settings**](https://claude.ai/admin-settings/claude-code). Settings saved there [replace most Claude Code settings you deploy to devices](https://code.claude.com/docs/en/managed-settings#how-claude-code-combines-managed-sources), so copy those in too. With the block in place, the command to turn off the sandbox stops with a message that begins "Your admin doesn't allow".
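
One way to carry your device settings over is to add the block to a copy of them. This sketch assumes `jq` is installed and that your deployed settings are in one JSON file. The helper name is hypothetical.

```bash
# Hypothetical helper: print the JSON settings in file $1 with the block added.
# Assumes jq. The assignment creates "remoteTools" if it's missing and keeps all other keys.
add_sandbox_block() {
  jq '.remoteTools.allowWithoutSandbox = false' "$1"
}
```

For example, run `add_sandbox_block device-settings.json`, where the file name is a placeholder. Review the output, then paste it into **Managed settings**. The original file isn't changed.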

To have members' computers install packages from your organization's mirror, see [Use a package mirror](/docs/claude-science-in-claude/tools-and-environments#use-a-package-mirror).

### Organizations with customer-managed encryption keys

If your organization uses customer-managed encryption keys (CMEK), an Owner can let members run code [on their own computers](#on-your-own-computer) and [over SSH](#connect-over-ssh), unless the key covers only some workspaces. If your organization [keeps **Chat and Cowork unified** off](/docs/claude-science-in-claude/overview#organizations-without-chat-and-cowork-unified) or has [zero data retention for Claude Code](/docs/claude-science-in-claude/overview#organizations-with-zero-data-retention), set up Claude Science in Cowork first.

To let members run code on these machines:

1. In [**Organization settings > Claude Science**](https://claude.ai/admin-settings/claude-science), turn on **Members' computers**, which is off by default.
2. For SSH, leave **SSH** on, and turn on **Desktop** in [**Organization settings > Claude Code**](https://claude.ai/admin-settings/claude-code). **Desktop** also applies outside Claude Science.

With **Chat and Cowork unified** on, members outside HIPAA organizations who can't select **Add compute** can [add an SSH connection and start a session on it](https://code.claude.com/docs/en/desktop-ssh) in the desktop app's **Code** tab. Then they can ask Claude in a new chat to use that machine over SSH.

Code runs on these machines only when members send their messages from the desktop app on their computer, not from the web or a phone. Claude Science can't use remote control in these organizations. [Auto-review](/docs/claude-science-in-claude/core-concepts#auto-review) isn't available either.

### HIPAA organizations

In a HIPAA organization, an Owner can let members run code in a [virtual machine on their Mac or Windows PC](#on-your-own-computer), and on a server or cluster [over SSH](#connect-over-ssh). Claude Science can't use remote control in these organizations.

> [!WARNING]
>
> Claude Science is not HIPAA eligible and isn't covered under your Business Associate Agreement (BAA), including the code Claude runs on members' computers and on machines they connect to over SSH. You must keep protected health information (PHI) out of Claude Science.

After you [set up Claude Science](/docs/claude-science-in-claude/overview#hipaa-organizations):

1. In [**Organization settings > Claude Science**](https://claude.ai/admin-settings/claude-science), turn on **Members' computers** and accept the notice. SSH needs this too, even for shell commands.
2. On the same page, choose whether to allow **SSH**, where shell commands run with no sandbox. It starts off, unless it's already on for the standalone app.
3. To add an SSH machine, members need access to Claude Code. Before you give access to members who don't have it yet, ask them to copy any work they need out of their Cowork task folders. Once they have access, their computers can [permanently delete Cowork tasks](/docs/cowork/hipaa-setup#when-claude-desktop-deletes-cowork-tasks) that have been inactive for longer than a set period, which is 30 days by default.
4. For SSH, also turn on **Desktop** in [**Organization settings > Claude Code**](https://claude.ai/admin-settings/claude-code). To let members use **Add compute** and reach their SSH machines from the web or a phone, turn on **Computer access** in [**Organization settings > Capabilities**](https://claude.ai/admin-settings/capabilities). These two settings also apply outside Claude Science. Leaving **Computer access** off isn't enough to block SSH in the desktop app.
5. If you use [custom roles](https://claude.ai/admin-settings/roles), turn on **Local code execution** for the roles that need it. To let a role use **Add compute**, also turn on **Claude Code** and **Computer access**.
6. Ask members to update the desktop app to version 19.39161 or later and turn on [**Let Claude Science run code on this computer**](#on-your-own-computer). If you limit SSH by role, have them update to version 20.35637.0 or later once it's available, because earlier versions stopped applying the limit when the standalone app closed. Until they update, you can leave **SSH** off.

In HIPAA organizations, Claude can't add files from these machines to the chat, and code in the virtual machine can't read files attached to the chat. To use their own data in the virtual machine, members select **+** in the message box, then **Add folder**.